---
# generated by https://github.com/hashicorp/terraform-plugin-docs
page_title: "anthropic_beta_agent Data Source - Anthropic"
subcategory: ""
description: |-
  A Managed Agents agent.
---

# anthropic_beta_agent (Data Source)

Retrieves a Managed Agents `agent` by its identifier, optionally at a specific version.
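
## Example Usage

A minimal sketch of reading an agent and exposing two of its attributes. It assumes the provider is already configured; the agent ID, the `example` label, and the output names are hypothetical.

```terraform
# Read the most recent version of an agent.
data "anthropic_beta_agent" "example" {
  agent_id = "your-agent-id" # hypothetical placeholder
}

# Hypothetical outputs exposing read-only attributes.
output "agent_name" {
  value = data.anthropic_beta_agent.example.name
}

output "agent_model" {
  value = data.anthropic_beta_agent.example.model.id
}
```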



<!-- schema generated by tfplugindocs -->
## Schema

### Required

- `agent_id` (String) Unique identifier of the agent to retrieve.

### Optional

- `betas` (List of String) Values to send in the `anthropic-beta` header, in addition to `managed-agents-2026-04-01` (always sent) and the provider's `betas`.
- `version` (Number) Agent version. Omit for the most recent version. Must be at least 1 if specified.
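
The optional arguments might be combined as in this sketch, which pins a version and sends one extra beta value. The agent ID, the version number, and the beta value are hypothetical.

```terraform
data "anthropic_beta_agent" "pinned" {
  agent_id = "your-agent-id" # hypothetical placeholder
  version  = 3               # hypothetical; must be at least 1

  # Hypothetical value, sent in addition to managed-agents-2026-04-01
  # and the provider's own betas.
  betas = ["example-beta-value"]
}
```

Pinning `version` keeps the configuration reading the same agent version after newer ones are created.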

### Read-Only

- `archived_at` (String) When the agent was archived. Null if not archived.
- `created_at` (String) When the agent was created, as an RFC 3339 timestamp.
- `description` (String)
- `execution_identity` (Attributes) Execution principal for runs of this agent. Always present; uses the `service_account` variant (`{"type": "service_account"}`) when runs carry no customer-named principal. (see [below for nested schema](#nestedatt--execution_identity))
- `id` (String) Unique identifier of the retrieved agent.
- `mcp_servers` (Attributes List) (see [below for nested schema](#nestedatt--mcp_servers))
- `metadata` (Map of String)
- `model` (Attributes) Model identifier and configuration. (see [below for nested schema](#nestedatt--model))
- `multiagent` (Attributes) Multiagent orchestration configuration. Null when the agent is single-threaded. (see [below for nested schema](#nestedatt--multiagent))
- `name` (String)
- `skills` (Attributes List) (see [below for nested schema](#nestedatt--skills))
- `system` (String)
- `tools` (Attributes List) (see [below for nested schema](#nestedatt--tools))
- `updated_at` (String) When the agent was last updated, as an RFC 3339 timestamp.
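
Because `archived_at` is null for an agent that is not archived, it can drive a guard. One possible sketch, assuming Terraform 1.2 or later (for `postcondition`) and a hypothetical agent ID:

```terraform
data "anthropic_beta_agent" "active" {
  agent_id = "your-agent-id" # hypothetical placeholder

  lifecycle {
    # Raise an error if the agent has been archived (Terraform 1.2+).
    postcondition {
      condition     = self.archived_at == null
      error_message = "The referenced agent is archived."
    }
  }
}
```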

<a id="nestedatt--execution_identity"></a>
### Nested Schema for `execution_identity`

Read-Only:

- `aws_role` (Attributes) (see [below for nested schema](#nestedatt--execution_identity--aws_role))
- `service_account` (Attributes) (see [below for nested schema](#nestedatt--execution_identity--service_account))

<a id="nestedatt--execution_identity--aws_role"></a>
### Nested Schema for `execution_identity.aws_role`

Read-Only:

- `role_arn` (String) The IAM role's ARN.
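
A sketch of reading the role ARN. The agent ID and output name are hypothetical.

```terraform
data "anthropic_beta_agent" "example" {
  agent_id = "your-agent-id" # hypothetical placeholder
}

output "execution_role_arn" {
  # try() falls back to null if the expression cannot be evaluated.
  value = try(data.anthropic_beta_agent.example.execution_identity.aws_role.role_arn, null)
}
```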


<a id="nestedatt--execution_identity--service_account"></a>
### Nested Schema for `execution_identity.service_account`



<a id="nestedatt--mcp_servers"></a>
### Nested Schema for `mcp_servers`

Read-Only:

- `url` (Attributes) (see [below for nested schema](#nestedatt--mcp_servers--url))

<a id="nestedatt--mcp_servers--url"></a>
### Nested Schema for `mcp_servers.url`

Read-Only:

- `name` (String)
- `url` (String, Sensitive)
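
Since the inner `url` is sensitive, Terraform requires any root module output that contains it to be marked sensitive. A minimal sketch, assuming `mcp_servers` is a non-null list with unique server names; the agent ID and output name are hypothetical.

```terraform
data "anthropic_beta_agent" "example" {
  agent_id = "your-agent-id" # hypothetical placeholder
}

output "mcp_server_urls" {
  # Assumption: server names are unique, so they can serve as map keys.
  value = {
    for s in data.anthropic_beta_agent.example.mcp_servers :
    s.url.name => s.url.url if s.url != null
  }
  sensitive = true # required because s.url.url is sensitive
}
```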



<a id="nestedatt--model"></a>
### Nested Schema for `model`

Read-Only:

- `effort` (Attributes) How hard Claude works on each inference call. One of `low`, `medium`, `high`, `xhigh`, or `max`. Always present; resolved to the per-model default at save time when not supplied. (see [below for nested schema](#nestedatt--model--effort))
- `id` (String) The model that powers the agent. See [models](https://docs.anthropic.com/en/docs/models-overview) for additional details and options.
- `inference_geo` (String) Geographic region for model inference. When unset, requests fall back to the workspace's `default_inference_geo`.
- `speed` (String) Inference speed mode. `fast` generates output tokens significantly faster at premium pricing. Defaults to `standard`. Not all models support `fast`; invalid combinations are rejected at create time. Available values: `standard`, `fast`.
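
The model settings could be summarized as in this sketch. The agent ID and output name are hypothetical.

```terraform
data "anthropic_beta_agent" "example" {
  agent_id = "your-agent-id" # hypothetical placeholder
}

output "model_summary" {
  value = {
    id      = data.anthropic_beta_agent.example.model.id
    is_fast = data.anthropic_beta_agent.example.model.speed == "fast"
    geo     = data.anthropic_beta_agent.example.model.inference_geo
  }
}
```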

<a id="nestedatt--model--effort"></a>
### Nested Schema for `model.effort`

Read-Only:

- `high` (Attributes) (see [below for nested schema](#nestedatt--model--effort--high))
- `low` (Attributes) (see [below for nested schema](#nestedatt--model--effort--low))
- `max` (Attributes) (see [below for nested schema](#nestedatt--model--effort--max))
- `medium` (Attributes) (see [below for nested schema](#nestedatt--model--effort--medium))
- `xhigh` (Attributes) (see [below for nested schema](#nestedatt--model--effort--xhigh))
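
Because `effort` is an object with one attribute per level rather than a string, the level name has to be derived. A sketch, assuming exactly one level is non-null; the agent ID and output name are hypothetical.

```terraform
data "anthropic_beta_agent" "example" {
  agent_id = "your-agent-id" # hypothetical placeholder
}

output "effort_level" {
  # Assumption: only the selected level is non-null; one() errors if several are.
  value = one([
    for level, cfg in data.anthropic_beta_agent.example.model.effort :
    level if cfg != null
  ])
}
```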

<a id="nestedatt--model--effort--high"></a>
### Nested Schema for `model.effort.high`


<a id="nestedatt--model--effort--low"></a>
### Nested Schema for `model.effort.low`


<a id="nestedatt--model--effort--max"></a>
### Nested Schema for `model.effort.max`


<a id="nestedatt--model--effort--medium"></a>
### Nested Schema for `model.effort.medium`


<a id="nestedatt--model--effort--xhigh"></a>
### Nested Schema for `model.effort.xhigh`




<a id="nestedatt--multiagent"></a>
### Nested Schema for `multiagent`

Read-Only:

- `coordinator` (Attributes) (see [below for nested schema](#nestedatt--multiagent--coordinator))
- `multiagent_20261001` (Attributes) (see [below for nested schema](#nestedatt--multiagent--multiagent_20261001))

<a id="nestedatt--multiagent--coordinator"></a>
### Nested Schema for `multiagent.coordinator`

Read-Only:

- `agents` (Attributes List) Agents the coordinator may spawn as session threads, each resolved to a specific version. (see [below for nested schema](#nestedatt--multiagent--coordinator--agents))

<a id="nestedatt--multiagent--coordinator--agents"></a>
### Nested Schema for `multiagent.coordinator.agents`

Read-Only:

- `advisor` (Attributes) (see [below for nested schema](#nestedatt--multiagent--coordinator--agents--advisor))
- `agent` (Attributes) (see [below for nested schema](#nestedatt--multiagent--coordinator--agents--agent))

<a id="nestedatt--multiagent--coordinator--agents--advisor"></a>
### Nested Schema for `multiagent.coordinator.agents.advisor`

Read-Only:

- `model` (String) The advisor model ID.


<a id="nestedatt--multiagent--coordinator--agents--agent"></a>
### Nested Schema for `multiagent.coordinator.agents.agent`

Read-Only:

- `id` (String)
- `version` (Number)
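
Each entry resolves to a specific version, so the coordinator's agents can be looked up at exactly those versions. A sketch, assuming each ID and version pair appears once; the agent ID and labels are hypothetical.

```terraform
data "anthropic_beta_agent" "coordinator" {
  agent_id = "your-agent-id" # hypothetical placeholder
}

data "anthropic_beta_agent" "members" {
  # try() yields an empty list when multiagent or coordinator is null.
  # Entries with a null `agent` are skipped.
  for_each = {
    for a in try(data.anthropic_beta_agent.coordinator.multiagent.coordinator.agents, []) :
    "${a.agent.id}:${a.agent.version}" => a.agent if a.agent != null
  }

  agent_id = each.value.id
  version  = each.value.version
}
```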




<a id="nestedatt--multiagent--multiagent_20261001"></a>
### Nested Schema for `multiagent.multiagent_20261001`

Read-Only:

- `advisor` (Attributes) Whether the session's primary thread can consult an advisor model. (see [below for nested schema](#nestedatt--multiagent--multiagent_20261001--advisor))
- `subagents` (Attributes) Whether the agent can spawn session threads. (see [below for nested schema](#nestedatt--multiagent--multiagent_20261001--subagents))
- `workflows` (Attributes) Whether the agent can start workflow runs. (see [below for nested schema](#nestedatt--multiagent--multiagent_20261001--workflows))
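
Each of these settings is an `enabled`/`disabled` pair, which can be reduced to booleans. A minimal sketch, assuming `enabled` is null when a capability is disabled; the agent ID, local, and output names are hypothetical.

```terraform
data "anthropic_beta_agent" "example" {
  agent_id = "your-agent-id" # hypothetical placeholder
}

locals {
  # Null when multiagent itself is null (a single-threaded agent).
  multiagent = try(data.anthropic_beta_agent.example.multiagent.multiagent_20261001, null)
}

output "multiagent_capabilities" {
  # Assumption: a non-null `enabled` object means the capability is on.
  value = {
    advisor   = try(local.multiagent.advisor.enabled, null) != null
    subagents = try(local.multiagent.subagents.enabled, null) != null
    workflows = try(local.multiagent.workflows.enabled, null) != null
  }
}
```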

<a id="nestedatt--multiagent--multiagent_20261001--advisor"></a>
### Nested Schema for `multiagent.multiagent_20261001.advisor`

Read-Only:

- `disabled` (Attributes) (see [below for nested schema](#nestedatt--multiagent--multiagent_20261001--advisor--disabled))
- `enabled` (Attributes) (see [below for nested schema](#nestedatt--multiagent--multiagent_20261001--advisor--enabled))

<a id="nestedatt--multiagent--multiagent_20261001--advisor--disabled"></a>
### Nested Schema for `multiagent.multiagent_20261001.advisor.disabled`


<a id="nestedatt--multiagent--multiagent_20261001--advisor--enabled"></a>
### Nested Schema for `multiagent.multiagent_20261001.advisor.enabled`

Read-Only:

- `model` (String) The advisor model ID.



<a id="nestedatt--multiagent--multiagent_20261001--subagents"></a>
### Nested Schema for `multiagent.multiagent_20261001.subagents`

Read-Only:

- `disabled` (Attributes) (see [below for nested schema](#nestedatt--multiagent--multiagent_20261001--subagents--disabled))
- `enabled` (Attributes) (see [below for nested schema](#nestedatt--multiagent--multiagent_20261001--subagents--enabled))

<a id="nestedatt--multiagent--multiagent_20261001--subagents--disabled"></a>
### Nested Schema for `multiagent.multiagent_20261001.subagents.disabled`


<a id="nestedatt--multiagent--multiagent_20261001--subagents--enabled"></a>
### Nested Schema for `multiagent.multiagent_20261001.subagents.enabled`

Read-Only:

- `inline_agents` (Attributes) Whether the agent can define inline agents, which are not saved, when it spawns session threads. (see [below for nested schema](#nestedatt--multiagent--multiagent_20261001--subagents--enabled--inline_agents))
- `predefined_agents` (Attributes List) Saved agents that this agent can spawn as session threads, each resolved to a specific version. (see [below for nested schema](#nestedatt--multiagent--multiagent_20261001--subagents--enabled--predefined_agents))

<a id="nestedatt--multiagent--multiagent_20261001--subagents--enabled--inline_agents"></a>
### Nested Schema for `multiagent.multiagent_20261001.subagents.enabled.inline_agents`

Read-Only:

- `disabled` (Attributes) (see [below for nested schema](#nestedatt--multiagent--multiagent_20261001--subagents--enabled--inline_agents--disabled))
- `enabled` (Attributes) (see [below for nested schema](#nestedatt--multiagent--multiagent_20261001--subagents--enabled--inline_agents--enabled))

<a id="nestedatt--multiagent--multiagent_20261001--subagents--enabled--inline_agents--disabled"></a>
### Nested Schema for `multiagent.multiagent_20261001.subagents.enabled.inline_agents.disabled`


<a id="nestedatt--multiagent--multiagent_20261001--subagents--enabled--inline_agents--enabled"></a>
### Nested Schema for `multiagent.multiagent_20261001.subagents.enabled.inline_agents.enabled`



<a id="nestedatt--multiagent--multiagent_20261001--subagents--enabled--predefined_agents"></a>
### Nested Schema for `multiagent.multiagent_20261001.subagents.enabled.predefined_agents`

Read-Only:

- `id` (String)
- `version` (Number)




<a id="nestedatt--multiagent--multiagent_20261001--workflows"></a>
### Nested Schema for `multiagent.multiagent_20261001.workflows`

Read-Only:

- `disabled` (Attributes) (see [below for nested schema](#nestedatt--multiagent--multiagent_20261001--workflows--disabled))
- `enabled` (Attributes) (see [below for nested schema](#nestedatt--multiagent--multiagent_20261001--workflows--enabled))

<a id="nestedatt--multiagent--multiagent_20261001--workflows--disabled"></a>
### Nested Schema for `multiagent.multiagent_20261001.workflows.disabled`


<a id="nestedatt--multiagent--multiagent_20261001--workflows--enabled"></a>
### Nested Schema for `multiagent.multiagent_20261001.workflows.enabled`

Read-Only:

- `inline_agents` (Attributes) Whether a run's plan can define inline agents, which are not saved. (see [below for nested schema](#nestedatt--multiagent--multiagent_20261001--workflows--enabled--inline_agents))
- `predefined_agents` (Attributes List) Saved agents that a run's plan can use, each resolved to a specific version. (see [below for nested schema](#nestedatt--multiagent--multiagent_20261001--workflows--enabled--predefined_agents))

<a id="nestedatt--multiagent--multiagent_20261001--workflows--enabled--inline_agents"></a>
### Nested Schema for `multiagent.multiagent_20261001.workflows.enabled.inline_agents`

Read-Only:

- `disabled` (Attributes) (see [below for nested schema](#nestedatt--multiagent--multiagent_20261001--workflows--enabled--inline_agents--disabled))
- `enabled` (Attributes) (see [below for nested schema](#nestedatt--multiagent--multiagent_20261001--workflows--enabled--inline_agents--enabled))

<a id="nestedatt--multiagent--multiagent_20261001--workflows--enabled--inline_agents--disabled"></a>
### Nested Schema for `multiagent.multiagent_20261001.workflows.enabled.inline_agents.disabled`


<a id="nestedatt--multiagent--multiagent_20261001--workflows--enabled--inline_agents--enabled"></a>
### Nested Schema for `multiagent.multiagent_20261001.workflows.enabled.inline_agents.enabled`



<a id="nestedatt--multiagent--multiagent_20261001--workflows--enabled--predefined_agents"></a>
### Nested Schema for `multiagent.multiagent_20261001.workflows.enabled.predefined_agents`

Read-Only:

- `id` (String)
- `version` (Number)
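
The subagent and workflow `predefined_agents` lists share the same shape, so both can be listed the same way. A sketch, assuming `enabled` is null when the capability is off; the agent ID, names, and the `id@version` label format are hypothetical.

```terraform
data "anthropic_beta_agent" "example" {
  agent_id = "your-agent-id" # hypothetical placeholder
}

locals {
  multiagent = try(data.anthropic_beta_agent.example.multiagent.multiagent_20261001, null)
}

output "predefined_agents" {
  # Assumption: a disabled capability has a null `enabled`, so try() returns [].
  value = {
    subagents = try([for a in local.multiagent.subagents.enabled.predefined_agents : "${a.id}@${a.version}"], [])
    workflows = try([for a in local.multiagent.workflows.enabled.predefined_agents : "${a.id}@${a.version}"], [])
  }
}
```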






<a id="nestedatt--skills"></a>
### Nested Schema for `skills`

Read-Only:

- `anthropic` (Attributes) (see [below for nested schema](#nestedatt--skills--anthropic))
- `custom` (Attributes) (see [below for nested schema](#nestedatt--skills--custom))

<a id="nestedatt--skills--anthropic"></a>
### Nested Schema for `skills.anthropic`

Read-Only:

- `skill_id` (String)
- `version` (String)


<a id="nestedatt--skills--custom"></a>
### Nested Schema for `skills.custom`

Read-Only:

- `skill_id` (String)
- `version` (String)
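
Both skill variants expose `skill_id` and `version`, so they can be normalized into one list. A sketch, assuming each entry sets exactly one of `anthropic` or `custom`; the agent ID, output name, and `source` key are hypothetical.

```terraform
data "anthropic_beta_agent" "example" {
  agent_id = "your-agent-id" # hypothetical placeholder
}

output "skills" {
  # Assumption: the unused variant is null, so try() falls through to the other one.
  value = [
    for s in data.anthropic_beta_agent.example.skills : {
      source   = s.anthropic != null ? "anthropic" : "custom"
      skill_id = try(s.anthropic.skill_id, s.custom.skill_id)
      version  = try(s.anthropic.version, s.custom.version)
    }
  ]
}
```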



<a id="nestedatt--tools"></a>
### Nested Schema for `tools`

Read-Only:

- `agent_toolset_20260401` (Attributes) (see [below for nested schema](#nestedatt--tools--agent_toolset_20260401))
- `custom` (Attributes) (see [below for nested schema](#nestedatt--tools--custom))
- `mcp_toolset` (Attributes) (see [below for nested schema](#nestedatt--tools--mcp_toolset))

<a id="nestedatt--tools--agent_toolset_20260401"></a>
### Nested Schema for `tools.agent_toolset_20260401`

Read-Only:

- `configs` (Attributes List) (see [below for nested schema](#nestedatt--tools--agent_toolset_20260401--configs))
- `default_config` (Attributes) Resolved default configuration for agent tools. (see [below for nested schema](#nestedatt--tools--agent_toolset_20260401--default_config))

<a id="nestedatt--tools--agent_toolset_20260401--configs"></a>
### Nested Schema for `tools.agent_toolset_20260401.configs`

Read-Only:

- `bash` (Attributes) (see [below for nested schema](#nestedatt--tools--agent_toolset_20260401--configs--bash))
- `edit` (Attributes) (see [below for nested schema](#nestedatt--tools--agent_toolset_20260401--configs--edit))
- `glob` (Attributes) (see [below for nested schema](#nestedatt--tools--agent_toolset_20260401--configs--glob))
- `grep` (Attributes) (see [below for nested schema](#nestedatt--tools--agent_toolset_20260401--configs--grep))
- `read` (Attributes) (see [below for nested schema](#nestedatt--tools--agent_toolset_20260401--configs--read))
- `web_fetch` (Attributes) (see [below for nested schema](#nestedatt--tools--agent_toolset_20260401--configs--web_fetch))
- `web_search` (Attributes) (see [below for nested schema](#nestedatt--tools--agent_toolset_20260401--configs--web_search))
- `write` (Attributes) (see [below for nested schema](#nestedatt--tools--agent_toolset_20260401--configs--write))
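
The per-tool entries can be collapsed into a map of tool name to `enabled`. A sketch, assuming unused tool attributes in each entry are null and every tool exposes `enabled`; the agent ID, local, and output names are hypothetical. Tools without an entry in `configs` do not appear in the result.

```terraform
data "anthropic_beta_agent" "example" {
  agent_id = "your-agent-id" # hypothetical placeholder
}

locals {
  # Collect the configs of every agent toolset entry into one flat list.
  tool_configs = flatten([
    for t in data.anthropic_beta_agent.example.tools :
    t.agent_toolset_20260401.configs if t.agent_toolset_20260401 != null
  ])
}

output "tool_enabled" {
  # Assumption: unused tools are null and every tool has an `enabled` attribute.
  value = merge([
    for c in local.tool_configs :
    { for name, cfg in c : name => cfg.enabled if cfg != null }
  ]...)
}
```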

<a id="nestedatt--tools--agent_toolset_20260401--configs--bash"></a>
### Nested Schema for `tools.agent_toolset_20260401.configs.bash`

Read-Only:

- `enabled` (Boolean)
- `permission_policy` (Attributes) Permission policy for tool execution. (see [below for nested schema](#nestedatt--tools--agent_toolset_20260401--configs--bash--permission_policy))

<a id="nestedatt--tools--agent_toolset_20260401--configs--bash--permission_policy"></a>
### Nested Schema for `tools.agent_toolset_20260401.configs.bash.permission_policy`

Read-Only:

- `always_allow` (Attributes) (see [below for nested schema](#nestedatt--tools--agent_toolset_20260401--configs--bash--permission_policy--always_allow))
- `always_ask` (Attributes) (see [below for nested schema](#nestedatt--tools--agent_toolset_20260401--configs--bash--permission_policy--always_ask))
- `auto` (Attributes) (see [below for nested schema](#nestedatt--tools--agent_toolset_20260401--configs--bash--permission_policy--auto))
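
The active policy is identified by which nested attribute is set. A minimal sketch for `bash`, assuming at most one `bash` entry exists and only the selected policy is non-null; the agent ID, local, and output names are hypothetical.

```terraform
data "anthropic_beta_agent" "example" {
  agent_id = "your-agent-id" # hypothetical placeholder
}

locals {
  # Assumption: at most one bash entry; one() returns null if there is none.
  bash = one(flatten([
    for t in data.anthropic_beta_agent.example.tools : [
      for c in t.agent_toolset_20260401.configs : c.bash if c.bash != null
    ] if t.agent_toolset_20260401 != null
  ]))
}

output "bash_permission_policy" {
  # Assumption: only the selected policy attribute is non-null.
  value = local.bash == null ? null : one([
    for name, policy in local.bash.permission_policy : name if policy != null
  ])
}
```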

<a id="nestedatt--tools--agent_toolset_20260401--configs--bash--permission_policy--always_allow"></a>
### Nested Schema for `tools.agent_toolset_20260401.configs.bash.permission_policy.always_allow`


<a id="nestedatt--tools--agent_toolset_20260401--configs--bash--permission_policy--always_ask"></a>
### Nested Schema for `tools.agent_toolset_20260401.configs.bash.permission_policy.always_ask`


<a id="nestedatt--tools--agent_toolset_20260401--configs--bash--permission_policy--auto"></a>
### Nested Schema for `tools.agent_toolset_20260401.configs.bash.permission_policy.auto`




<a id="nestedatt--tools--agent_toolset_20260401--configs--edit"></a>
### Nested Schema for `tools.agent_toolset_20260401.configs.edit`

Read-Only:

- `enabled` (Boolean)
- `permission_policy` (Attributes) Permission policy for tool execution. (see [below for nested schema](#nestedatt--tools--agent_toolset_20260401--configs--edit--permission_policy))

<a id="nestedatt--tools--agent_toolset_20260401--configs--edit--permission_policy"></a>
### Nested Schema for `tools.agent_toolset_20260401.configs.edit.permission_policy`

Read-Only:

- `always_allow` (Attributes) (see [below for nested schema](#nestedatt--tools--agent_toolset_20260401--configs--edit--permission_policy--always_allow))
- `always_ask` (Attributes) (see [below for nested schema](#nestedatt--tools--agent_toolset_20260401--configs--edit--permission_policy--always_ask))
- `auto` (Attributes) (see [below for nested schema](#nestedatt--tools--agent_toolset_20260401--configs--edit--permission_policy--auto))

<a id="nestedatt--tools--agent_toolset_20260401--configs--edit--permission_policy--always_allow"></a>
### Nested Schema for `tools.agent_toolset_20260401.configs.edit.permission_policy.always_allow`


<a id="nestedatt--tools--agent_toolset_20260401--configs--edit--permission_policy--always_ask"></a>
### Nested Schema for `tools.agent_toolset_20260401.configs.edit.permission_policy.always_ask`


<a id="nestedatt--tools--agent_toolset_20260401--configs--edit--permission_policy--auto"></a>
### Nested Schema for `tools.agent_toolset_20260401.configs.edit.permission_policy.auto`




<a id="nestedatt--tools--agent_toolset_20260401--configs--glob"></a>
### Nested Schema for `tools.agent_toolset_20260401.configs.glob`

Read-Only:

- `enabled` (Boolean)
- `permission_policy` (Attributes) Permission policy for tool execution. (see [below for nested schema](#nestedatt--tools--agent_toolset_20260401--configs--glob--permission_policy))

<a id="nestedatt--tools--agent_toolset_20260401--configs--glob--permission_policy"></a>
### Nested Schema for `tools.agent_toolset_20260401.configs.glob.permission_policy`

Read-Only:

- `always_allow` (Attributes) (see [below for nested schema](#nestedatt--tools--agent_toolset_20260401--configs--glob--permission_policy--always_allow))
- `always_ask` (Attributes) (see [below for nested schema](#nestedatt--tools--agent_toolset_20260401--configs--glob--permission_policy--always_ask))
- `auto` (Attributes) (see [below for nested schema](#nestedatt--tools--agent_toolset_20260401--configs--glob--permission_policy--auto))

<a id="nestedatt--tools--agent_toolset_20260401--configs--glob--permission_policy--always_allow"></a>
### Nested Schema for `tools.agent_toolset_20260401.configs.glob.permission_policy.always_allow`


<a id="nestedatt--tools--agent_toolset_20260401--configs--glob--permission_policy--always_ask"></a>
### Nested Schema for `tools.agent_toolset_20260401.configs.glob.permission_policy.always_ask`


<a id="nestedatt--tools--agent_toolset_20260401--configs--glob--permission_policy--auto"></a>
### Nested Schema for `tools.agent_toolset_20260401.configs.glob.permission_policy.auto`




<a id="nestedatt--tools--agent_toolset_20260401--configs--grep"></a>
### Nested Schema for `tools.agent_toolset_20260401.configs.grep`

Read-Only:

- `enabled` (Boolean)
- `permission_policy` (Attributes) Permission policy for tool execution. (see [below for nested schema](#nestedatt--tools--agent_toolset_20260401--configs--grep--permission_policy))

<a id="nestedatt--tools--agent_toolset_20260401--configs--grep--permission_policy"></a>
### Nested Schema for `tools.agent_toolset_20260401.configs.grep.permission_policy`

Read-Only:

- `always_allow` (Attributes) (see [below for nested schema](#nestedatt--tools--agent_toolset_20260401--configs--grep--permission_policy--always_allow))
- `always_ask` (Attributes) (see [below for nested schema](#nestedatt--tools--agent_toolset_20260401--configs--grep--permission_policy--always_ask))
- `auto` (Attributes) (see [below for nested schema](#nestedatt--tools--agent_toolset_20260401--configs--grep--permission_policy--auto))

<a id="nestedatt--tools--agent_toolset_20260401--configs--grep--permission_policy--always_allow"></a>
### Nested Schema for `tools.agent_toolset_20260401.configs.grep.permission_policy.always_allow`


<a id="nestedatt--tools--agent_toolset_20260401--configs--grep--permission_policy--always_ask"></a>
### Nested Schema for `tools.agent_toolset_20260401.configs.grep.permission_policy.always_ask`


<a id="nestedatt--tools--agent_toolset_20260401--configs--grep--permission_policy--auto"></a>
### Nested Schema for `tools.agent_toolset_20260401.configs.grep.permission_policy.auto`




<a id="nestedatt--tools--agent_toolset_20260401--configs--read"></a>
### Nested Schema for `tools.agent_toolset_20260401.configs.read`

Read-Only:

- `enabled` (Boolean)
- `permission_policy` (Attributes) Permission policy for tool execution. (see [below for nested schema](#nestedatt--tools--agent_toolset_20260401--configs--read--permission_policy))

<a id="nestedatt--tools--agent_toolset_20260401--configs--read--permission_policy"></a>
### Nested Schema for `tools.agent_toolset_20260401.configs.read.permission_policy`

Read-Only:

- `always_allow` (Attributes) (see [below for nested schema](#nestedatt--tools--agent_toolset_20260401--configs--read--permission_policy--always_allow))
- `always_ask` (Attributes) (see [below for nested schema](#nestedatt--tools--agent_toolset_20260401--configs--read--permission_policy--always_ask))
- `auto` (Attributes) (see [below for nested schema](#nestedatt--tools--agent_toolset_20260401--configs--read--permission_policy--auto))

<a id="nestedatt--tools--agent_toolset_20260401--configs--read--permission_policy--always_allow"></a>
### Nested Schema for `tools.agent_toolset_20260401.configs.read.permission_policy.always_allow`


<a id="nestedatt--tools--agent_toolset_20260401--configs--read--permission_policy--always_ask"></a>
### Nested Schema for `tools.agent_toolset_20260401.configs.read.permission_policy.always_ask`


<a id="nestedatt--tools--agent_toolset_20260401--configs--read--permission_policy--auto"></a>
### Nested Schema for `tools.agent_toolset_20260401.configs.read.permission_policy.auto`




<a id="nestedatt--tools--agent_toolset_20260401--configs--web_fetch"></a>
### Nested Schema for `tools.agent_toolset_20260401.configs.web_fetch`

Read-Only:

- `allowed_domains` (List of String)
- `blocked_domains` (List of String)
- `enabled` (Boolean)
- `max_content_tokens` (Number)
- `permission_policy` (Attributes) Permission policy for tool execution. (see [below for nested schema](#nestedatt--tools--agent_toolset_20260401--configs--web_fetch--permission_policy))
- `url_sources` (Attributes) Which sources contribute URLs the tool may fetch, always in the object form. Null when not set, which allows every source. (see [below for nested schema](#nestedatt--tools--agent_toolset_20260401--configs--web_fetch--url_sources))

<a id="nestedatt--tools--agent_toolset_20260401--configs--web_fetch--permission_policy"></a>
### Nested Schema for `tools.agent_toolset_20260401.configs.web_fetch.permission_policy`

Read-Only:

- `always_allow` (Attributes) (see [below for nested schema](#nestedatt--tools--agent_toolset_20260401--configs--web_fetch--permission_policy--always_allow))
- `always_ask` (Attributes) (see [below for nested schema](#nestedatt--tools--agent_toolset_20260401--configs--web_fetch--permission_policy--always_ask))
- `auto` (Attributes) (see [below for nested schema](#nestedatt--tools--agent_toolset_20260401--configs--web_fetch--permission_policy--auto))

<a id="nestedatt--tools--agent_toolset_20260401--configs--web_fetch--permission_policy--always_allow"></a>
### Nested Schema for `tools.agent_toolset_20260401.configs.web_fetch.permission_policy.always_allow`


<a id="nestedatt--tools--agent_toolset_20260401--configs--web_fetch--permission_policy--always_ask"></a>
### Nested Schema for `tools.agent_toolset_20260401.configs.web_fetch.permission_policy.always_ask`


<a id="nestedatt--tools--agent_toolset_20260401--configs--web_fetch--permission_policy--auto"></a>
### Nested Schema for `tools.agent_toolset_20260401.configs.web_fetch.permission_policy.auto`



<a id="nestedatt--tools--agent_toolset_20260401--configs--web_fetch--url_sources"></a>
### Nested Schema for `tools.agent_toolset_20260401.configs.web_fetch.url_sources`

Read-Only:

- `client_tool_results` (Attributes) Which custom tools' results contribute URLs that may be fetched. Null when not set, which allows every custom tool's results. (see [below for nested schema](#nestedatt--tools--agent_toolset_20260401--configs--web_fetch--url_sources--client_tool_results))
- `server_tool_results` (Attributes) Which of the `web_search` and `web_fetch` tools' results contribute URLs that may be fetched. Null when not set, which allows both. (see [below for nested schema](#nestedatt--tools--agent_toolset_20260401--configs--web_fetch--url_sources--server_tool_results))
- `user_input` (Attributes) Whether URLs in the text of user messages may be fetched. Null when not set, which allows them. (see [below for nested schema](#nestedatt--tools--agent_toolset_20260401--configs--web_fetch--url_sources--user_input))
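
Null means "allowed" at each of these levels, so user-message URLs are blocked only when `user_input.none` is set. A sketch of that check, assuming at most one `web_fetch` entry and a null `none` when it is not selected; the agent ID, local, and output names are hypothetical. It does not consider whether `web_fetch` itself is enabled.

```terraform
data "anthropic_beta_agent" "example" {
  agent_id = "your-agent-id" # hypothetical placeholder
}

locals {
  # Assumption: at most one web_fetch entry across the toolset configs.
  web_fetch = one(flatten([
    for t in data.anthropic_beta_agent.example.tools : [
      for c in t.agent_toolset_20260401.configs : c.web_fetch if c.web_fetch != null
    ] if t.agent_toolset_20260401 != null
  ]))
}

output "user_message_urls_allowed" {
  # True unless `none` is set; a null url_sources or user_input also yields true.
  value = try(local.web_fetch.url_sources.user_input.none, null) == null
}
```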

<a id="nestedatt--tools--agent_toolset_20260401--configs--web_fetch--url_sources--client_tool_results"></a>
### Nested Schema for `tools.agent_toolset_20260401.configs.web_fetch.url_sources.client_tool_results`

Read-Only:

- `all` (Attributes) (see [below for nested schema](#nestedatt--tools--agent_toolset_20260401--configs--web_fetch--url_sources--client_tool_results--all))
- `except` (Attributes) (see [below for nested schema](#nestedatt--tools--agent_toolset_20260401--configs--web_fetch--url_sources--client_tool_results--except))
- `none` (Attributes) (see [below for nested schema](#nestedatt--tools--agent_toolset_20260401--configs--web_fetch--url_sources--client_tool_results--none))
- `only` (Attributes) (see [below for nested schema](#nestedatt--tools--agent_toolset_20260401--configs--web_fetch--url_sources--client_tool_results--only))

<a id="nestedatt--tools--agent_toolset_20260401--configs--web_fetch--url_sources--client_tool_results--all"></a>
### Nested Schema for `tools.agent_toolset_20260401.configs.web_fetch.url_sources.client_tool_results.all`


<a id="nestedatt--tools--agent_toolset_20260401--configs--web_fetch--url_sources--client_tool_results--except"></a>
### Nested Schema for `tools.agent_toolset_20260401.configs.web_fetch.url_sources.client_tool_results.except`

Read-Only:

- `tools` (Attributes List) The tools whose results do not contribute URLs. Between 1 and 128 entries, each with a unique name. An empty list is rejected; use `all` to exclude no tools. (see [below for nested schema](#nestedatt--tools--agent_toolset_20260401--configs--web_fetch--url_sources--client_tool_results--except--tools))

<a id="nestedatt--tools--agent_toolset_20260401--configs--web_fetch--url_sources--client_tool_results--except--tools"></a>
### Nested Schema for `tools.agent_toolset_20260401.configs.web_fetch.url_sources.client_tool_results.except.tools`

Read-Only:

- `name` (String) Name of the tool. Matched exactly and case-sensitively.



<a id="nestedatt--tools--agent_toolset_20260401--configs--web_fetch--url_sources--client_tool_results--none"></a>
### Nested Schema for `tools.agent_toolset_20260401.configs.web_fetch.url_sources.client_tool_results.none`


<a id="nestedatt--tools--agent_toolset_20260401--configs--web_fetch--url_sources--client_tool_results--only"></a>
### Nested Schema for `tools.agent_toolset_20260401.configs.web_fetch.url_sources.client_tool_results.only`

Read-Only:

- `tools` (Attributes List) The tools whose results contribute URLs. Between 1 and 128 entries, each with a unique name. An empty list is rejected; use `none` to exclude every tool. (see [below for nested schema](#nestedatt--tools--agent_toolset_20260401--configs--web_fetch--url_sources--client_tool_results--only--tools))

<a id="nestedatt--tools--agent_toolset_20260401--configs--web_fetch--url_sources--client_tool_results--only--tools"></a>
### Nested Schema for `tools.agent_toolset_20260401.configs.web_fetch.url_sources.client_tool_results.only.tools`

Read-Only:

- `name` (String) Name of the tool. Matched exactly and case-sensitively.
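
The `all`, `except`, `none`, and `only` variants together decide whether a given custom tool's results contribute URLs. One way to evaluate that locally, assuming at most one `web_fetch` entry and null for unselected variants; the agent ID, tool name, local, and output names are hypothetical.

```terraform
data "anthropic_beta_agent" "example" {
  agent_id = "your-agent-id" # hypothetical placeholder
}

locals {
  tool_name = "lookup_docs" # hypothetical custom tool name

  # Assumption: at most one web_fetch entry across the toolset configs.
  web_fetch = one(flatten([
    for t in data.anthropic_beta_agent.example.tools : [
      for c in t.agent_toolset_20260401.configs : c.web_fetch if c.web_fetch != null
    ] if t.agent_toolset_20260401 != null
  ]))

  client = try(local.web_fetch.url_sources.client_tool_results, null)
}

output "tool_results_contribute_urls" {
  # Null allows every tool; contains() compares names case-sensitively.
  # Assumption: unselected variants are null, so the last branch covers all/none.
  value = (
    local.client == null ? true :
    local.client.only != null ? contains(local.client.only.tools[*].name, local.tool_name) :
    local.client.except != null ? !contains(local.client.except.tools[*].name, local.tool_name) :
    local.client.none == null
  )
}
```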




<a id="nestedatt--tools--agent_toolset_20260401--configs--web_fetch--url_sources--server_tool_results"></a>
### Nested Schema for `tools.agent_toolset_20260401.configs.web_fetch.url_sources.server_tool_results`

Read-Only:

- `all` (Attributes) (see [below for nested schema](#nestedatt--tools--agent_toolset_20260401--configs--web_fetch--url_sources--server_tool_results--all))
- `except` (Attributes) (see [below for nested schema](#nestedatt--tools--agent_toolset_20260401--configs--web_fetch--url_sources--server_tool_results--except))
- `none` (Attributes) (see [below for nested schema](#nestedatt--tools--agent_toolset_20260401--configs--web_fetch--url_sources--server_tool_results--none))
- `only` (Attributes) (see [below for nested schema](#nestedatt--tools--agent_toolset_20260401--configs--web_fetch--url_sources--server_tool_results--only))

<a id="nestedatt--tools--agent_toolset_20260401--configs--web_fetch--url_sources--server_tool_results--all"></a>
### Nested Schema for `tools.agent_toolset_20260401.configs.web_fetch.url_sources.server_tool_results.all`


<a id="nestedatt--tools--agent_toolset_20260401--configs--web_fetch--url_sources--server_tool_results--except"></a>
### Nested Schema for `tools.agent_toolset_20260401.configs.web_fetch.url_sources.server_tool_results.except`

Read-Only:

- `tools` (Attributes List) The tools whose results do not contribute URLs. Between 1 and 128 entries, each with a unique name. An empty list is rejected; use `all` to exclude no tools. (see [below for nested schema](#nestedatt--tools--agent_toolset_20260401--configs--web_fetch--url_sources--server_tool_results--except--tools))

<a id="nestedatt--tools--agent_toolset_20260401--configs--web_fetch--url_sources--server_tool_results--except--tools"></a>
### Nested Schema for `tools.agent_toolset_20260401.configs.web_fetch.url_sources.server_tool_results.except.tools`

Read-Only:

- `name` (String) Name of the tool. Matched exactly and case-sensitively.



<a id="nestedatt--tools--agent_toolset_20260401--configs--web_fetch--url_sources--server_tool_results--none"></a>
### Nested Schema for `tools.agent_toolset_20260401.configs.web_fetch.url_sources.server_tool_results.none`


<a id="nestedatt--tools--agent_toolset_20260401--configs--web_fetch--url_sources--server_tool_results--only"></a>
### Nested Schema for `tools.agent_toolset_20260401.configs.web_fetch.url_sources.server_tool_results.only`

Read-Only:

- `tools` (Attributes List) The tools whose results contribute URLs. Between 1 and 128 entries, each with a unique name. An empty list is rejected; use `none` to exclude every tool. (see [below for nested schema](#nestedatt--tools--agent_toolset_20260401--configs--web_fetch--url_sources--server_tool_results--only--tools))

<a id="nestedatt--tools--agent_toolset_20260401--configs--web_fetch--url_sources--server_tool_results--only--tools"></a>
### Nested Schema for `tools.agent_toolset_20260401.configs.web_fetch.url_sources.server_tool_results.only.tools`

Read-Only:

- `name` (String) Name of the tool. Matched exactly and case-sensitively.




<a id="nestedatt--tools--agent_toolset_20260401--configs--web_fetch--url_sources--user_input"></a>
### Nested Schema for `tools.agent_toolset_20260401.configs.web_fetch.url_sources.user_input`

Read-Only:

- `all` (Attributes) (see [below for nested schema](#nestedatt--tools--agent_toolset_20260401--configs--web_fetch--url_sources--user_input--all))
- `none` (Attributes) (see [below for nested schema](#nestedatt--tools--agent_toolset_20260401--configs--web_fetch--url_sources--user_input--none))

<a id="nestedatt--tools--agent_toolset_20260401--configs--web_fetch--url_sources--user_input--all"></a>
### Nested Schema for `tools.agent_toolset_20260401.configs.web_fetch.url_sources.user_input.all`


<a id="nestedatt--tools--agent_toolset_20260401--configs--web_fetch--url_sources--user_input--none"></a>
### Nested Schema for `tools.agent_toolset_20260401.configs.web_fetch.url_sources.user_input.none`





<a id="nestedatt--tools--agent_toolset_20260401--configs--web_search"></a>
### Nested Schema for `tools.agent_toolset_20260401.configs.web_search`

Read-Only:

- `allowed_domains` (List of String)
- `blocked_domains` (List of String)
- `enabled` (Boolean)
- `permission_policy` (Attributes) Permission policy for tool execution. (see [below for nested schema](#nestedatt--tools--agent_toolset_20260401--configs--web_search--permission_policy))
- `user_location` (Attributes) Approximate user location for search result localization. (see [below for nested schema](#nestedatt--tools--agent_toolset_20260401--configs--web_search--user_location))

<a id="nestedatt--tools--agent_toolset_20260401--configs--web_search--permission_policy"></a>
### Nested Schema for `tools.agent_toolset_20260401.configs.web_search.permission_policy`

Read-Only:

- `always_allow` (Attributes) (see [below for nested schema](#nestedatt--tools--agent_toolset_20260401--configs--web_search--permission_policy--always_allow))
- `always_ask` (Attributes) (see [below for nested schema](#nestedatt--tools--agent_toolset_20260401--configs--web_search--permission_policy--always_ask))
- `auto` (Attributes) (see [below for nested schema](#nestedatt--tools--agent_toolset_20260401--configs--web_search--permission_policy--auto))

<a id="nestedatt--tools--agent_toolset_20260401--configs--web_search--permission_policy--always_allow"></a>
### Nested Schema for `tools.agent_toolset_20260401.configs.web_search.permission_policy.always_allow`


<a id="nestedatt--tools--agent_toolset_20260401--configs--web_search--permission_policy--always_ask"></a>
### Nested Schema for `tools.agent_toolset_20260401.configs.web_search.permission_policy.always_ask`


<a id="nestedatt--tools--agent_toolset_20260401--configs--web_search--permission_policy--auto"></a>
### Nested Schema for `tools.agent_toolset_20260401.configs.web_search.permission_policy.auto`



<a id="nestedatt--tools--agent_toolset_20260401--configs--web_search--user_location"></a>
### Nested Schema for `tools.agent_toolset_20260401.configs.web_search.user_location`

Read-Only:

- `city` (String) City name.
- `country` (String) Two-letter ISO 3166-1 country code, uppercase.
- `region` (String) Region or state name.
- `timezone` (String) IANA timezone identifier, e.g. `America/Los_Angeles`.
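
One possible way to summarize the `web_search` domain lists together with the user location. This sketch assumes that `tools` is non-null, that `agent_toolset_20260401.configs` is a list, and that `web_search` and `user_location` are null when not set. The variable, local, and output names are hypothetical.

```terraform
# Hypothetical input: the ID of the agent to read.
variable "agent_id" {
  type = string
}

data "anthropic_beta_agent" "example" {
  agent_id = var.agent_id
}

locals {
  # Assumption: `configs` is a list, and only some entries carry `web_search`.
  web_search_configs = [
    for config in flatten([
      for tool in data.anthropic_beta_agent.example.tools :
      tool.agent_toolset_20260401.configs
      if tool.agent_toolset_20260401 != null
    ]) :
    config.web_search
    if try(config.web_search, null) != null
  ]
}

output "web_search_settings" {
  value = [
    for search in local.web_search_configs : {
      enabled         = search.enabled
      allowed_domains = search.allowed_domains
      blocked_domains = search.blocked_domains
      # Fall back to null when `user_location` is not set.
      country  = try(search.user_location.country, null)
      timezone = try(search.user_location.timezone, null)
    }
  ]
}
```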



<a id="nestedatt--tools--agent_toolset_20260401--configs--write"></a>
### Nested Schema for `tools.agent_toolset_20260401.configs.write`

Read-Only:

- `enabled` (Boolean)
- `permission_policy` (Attributes) Permission policy for tool execution. (see [below for nested schema](#nestedatt--tools--agent_toolset_20260401--configs--write--permission_policy))

<a id="nestedatt--tools--agent_toolset_20260401--configs--write--permission_policy"></a>
### Nested Schema for `tools.agent_toolset_20260401.configs.write.permission_policy`

Read-Only:

- `always_allow` (Attributes) (see [below for nested schema](#nestedatt--tools--agent_toolset_20260401--configs--write--permission_policy--always_allow))
- `always_ask` (Attributes) (see [below for nested schema](#nestedatt--tools--agent_toolset_20260401--configs--write--permission_policy--always_ask))
- `auto` (Attributes) (see [below for nested schema](#nestedatt--tools--agent_toolset_20260401--configs--write--permission_policy--auto))
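
A sketch of a postcondition (Terraform 1.2 or later) that fails when the `write` tool is configured with `always_allow`. It assumes that `tools` is non-null, that `agent_toolset_20260401.configs` is a list, and that only the selected policy variant is non-null. The variable name and error message are hypothetical.

```terraform
# Hypothetical input: the ID of the agent to read.
variable "agent_id" {
  type = string
}

data "anthropic_beta_agent" "example" {
  agent_id = var.agent_id

  lifecycle {
    postcondition {
      # Assumption: `always_allow` is non-null only when it is the selected policy.
      # Entries without a `write` config pass, because try() returns null for them.
      condition = alltrue([
        for config in flatten([
          for tool in self.tools :
          tool.agent_toolset_20260401.configs
          if tool.agent_toolset_20260401 != null
        ]) :
        try(config.write.permission_policy.always_allow, null) == null
      ])
      error_message = "The write tool must not use the always_allow permission policy."
    }
  }
}
```

The condition inspects only the `write` entry in `configs`; it does not look at `default_config`.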

<a id="nestedatt--tools--agent_toolset_20260401--configs--write--permission_policy--always_allow"></a>
### Nested Schema for `tools.agent_toolset_20260401.configs.write.permission_policy.always_allow`


<a id="nestedatt--tools--agent_toolset_20260401--configs--write--permission_policy--always_ask"></a>
### Nested Schema for `tools.agent_toolset_20260401.configs.write.permission_policy.always_ask`


<a id="nestedatt--tools--agent_toolset_20260401--configs--write--permission_policy--auto"></a>
### Nested Schema for `tools.agent_toolset_20260401.configs.write.permission_policy.auto`





<a id="nestedatt--tools--agent_toolset_20260401--default_config"></a>
### Nested Schema for `tools.agent_toolset_20260401.default_config`

Read-Only:

- `enabled` (Boolean)
- `permission_policy` (Attributes) Permission policy for tool execution. (see [below for nested schema](#nestedatt--tools--agent_toolset_20260401--default_config--permission_policy))

<a id="nestedatt--tools--agent_toolset_20260401--default_config--permission_policy"></a>
### Nested Schema for `tools.agent_toolset_20260401.default_config.permission_policy`

Read-Only:

- `always_allow` (Attributes) (see [below for nested schema](#nestedatt--tools--agent_toolset_20260401--default_config--permission_policy--always_allow))
- `always_ask` (Attributes) (see [below for nested schema](#nestedatt--tools--agent_toolset_20260401--default_config--permission_policy--always_ask))
- `auto` (Attributes) (see [below for nested schema](#nestedatt--tools--agent_toolset_20260401--default_config--permission_policy--auto))
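
The three variants have no nested attributes, so the policy is presumably identified by which one is set. A minimal sketch that turns this into a string, assuming that `tools` is non-null and that exactly one variant is non-null. The variable and output names are hypothetical.

```terraform
# Hypothetical input: the ID of the agent to read.
variable "agent_id" {
  type = string
}

data "anthropic_beta_agent" "example" {
  agent_id = var.agent_id
}

output "default_permission_policies" {
  value = [
    for tool in data.anthropic_beta_agent.example.tools :
    # Assumption: exactly one variant is non-null. try() returns null when
    # the path is null or when one() receives more than one name.
    try(one([
      for name, variant in tool.agent_toolset_20260401.default_config.permission_policy :
      name if variant != null
    ]), null)
    if tool.agent_toolset_20260401 != null
  ]
}
```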

<a id="nestedatt--tools--agent_toolset_20260401--default_config--permission_policy--always_allow"></a>
### Nested Schema for `tools.agent_toolset_20260401.default_config.permission_policy.always_allow`


<a id="nestedatt--tools--agent_toolset_20260401--default_config--permission_policy--always_ask"></a>
### Nested Schema for `tools.agent_toolset_20260401.default_config.permission_policy.always_ask`


<a id="nestedatt--tools--agent_toolset_20260401--default_config--permission_policy--auto"></a>
### Nested Schema for `tools.agent_toolset_20260401.default_config.permission_policy.auto`





<a id="nestedatt--tools--custom"></a>
### Nested Schema for `tools.custom`

Read-Only:

- `description` (String)
- `input_schema` (String) JSON Schema describing the custom tool's input parameters.
- `name` (String)
- `permission_policy` (Attributes) Permission policy for this tool. May be absent when no policy was set, in which case the policy is `always_allow`. (see [below for nested schema](#nestedatt--tools--custom--permission_policy))
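
A minimal sketch that decodes each custom tool's schema and applies the `always_allow` default. It assumes that `tools` is non-null, that `input_schema` holds JSON text, that custom tool names are unique, that an absent policy is reported as null, and that at most one policy variant is non-null. The variable and output names are hypothetical.

```terraform
# Hypothetical input: the ID of the agent to read.
variable "agent_id" {
  type = string
}

data "anthropic_beta_agent" "example" {
  agent_id = var.agent_id
}

output "custom_tools" {
  value = {
    # Assumption: names are unique, so they can serve as keys.
    for tool in data.anthropic_beta_agent.example.tools :
    tool.custom.name => {
      # Assumption: the string contains JSON text.
      input_schema = jsondecode(tool.custom.input_schema)

      # An absent policy means always_allow; otherwise report the non-null variant.
      permission_policy = tool.custom.permission_policy == null ? "always_allow" : one([
        for name, variant in tool.custom.permission_policy :
        name if variant != null
      ])
    }
    if tool.custom != null
  }
}
```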

<a id="nestedatt--tools--custom--permission_policy"></a>
### Nested Schema for `tools.custom.permission_policy`

Read-Only:

- `always_allow` (Attributes) (see [below for nested schema](#nestedatt--tools--custom--permission_policy--always_allow))
- `always_ask` (Attributes) (see [below for nested schema](#nestedatt--tools--custom--permission_policy--always_ask))
- `auto` (Attributes) (see [below for nested schema](#nestedatt--tools--custom--permission_policy--auto))

<a id="nestedatt--tools--custom--permission_policy--always_allow"></a>
### Nested Schema for `tools.custom.permission_policy.always_allow`


<a id="nestedatt--tools--custom--permission_policy--always_ask"></a>
### Nested Schema for `tools.custom.permission_policy.always_ask`


<a id="nestedatt--tools--custom--permission_policy--auto"></a>
### Nested Schema for `tools.custom.permission_policy.auto`




<a id="nestedatt--tools--mcp_toolset"></a>
### Nested Schema for `tools.mcp_toolset`

Read-Only:

- `configs` (Attributes List) (see [below for nested schema](#nestedatt--tools--mcp_toolset--configs))
- `default_config` (Attributes) Resolved default configuration for all tools from an MCP server. (see [below for nested schema](#nestedatt--tools--mcp_toolset--default_config))
- `mcp_server_name` (String)

<a id="nestedatt--tools--mcp_toolset--configs"></a>
### Nested Schema for `tools.mcp_toolset.configs`

Read-Only:

- `enabled` (Boolean)
- `name` (String)
- `permission_policy` (Attributes) Permission policy for tool execution. (see [below for nested schema](#nestedatt--tools--mcp_toolset--configs--permission_policy))
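
A sketch that groups MCP tool settings by server, reporting the default `enabled` value next to the tools that `configs` marks as enabled. It assumes that `tools` is non-null, that each `mcp_server_name` appears in at most one toolset, and that other tool kinds leave `mcp_toolset` null. The variable, output, and key names are hypothetical.

```terraform
# Hypothetical input: the ID of the agent to read.
variable "agent_id" {
  type = string
}

data "anthropic_beta_agent" "example" {
  agent_id = var.agent_id
}

output "mcp_tools_by_server" {
  value = {
    # Assumption: one toolset per server name, so the name is a unique key.
    for tool in data.anthropic_beta_agent.example.tools :
    tool.mcp_toolset.mcp_server_name => {
      # Null when `default_config` is not set.
      enabled_by_default = try(tool.mcp_toolset.default_config.enabled, null)

      # Tools listed in `configs` with enabled = true; empty when `configs` is null.
      enabled_in_configs = try([
        for config in tool.mcp_toolset.configs :
        config.name if config.enabled == true
      ], [])
    }
    if tool.mcp_toolset != null
  }
}
```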

<a id="nestedatt--tools--mcp_toolset--configs--permission_policy"></a>
### Nested Schema for `tools.mcp_toolset.configs.permission_policy`

Read-Only:

- `always_allow` (Attributes) (see [below for nested schema](#nestedatt--tools--mcp_toolset--configs--permission_policy--always_allow))
- `always_ask` (Attributes) (see [below for nested schema](#nestedatt--tools--mcp_toolset--configs--permission_policy--always_ask))
- `auto` (Attributes) (see [below for nested schema](#nestedatt--tools--mcp_toolset--configs--permission_policy--auto))

<a id="nestedatt--tools--mcp_toolset--configs--permission_policy--always_allow"></a>
### Nested Schema for `tools.mcp_toolset.configs.permission_policy.always_allow`


<a id="nestedatt--tools--mcp_toolset--configs--permission_policy--always_ask"></a>
### Nested Schema for `tools.mcp_toolset.configs.permission_policy.always_ask`


<a id="nestedatt--tools--mcp_toolset--configs--permission_policy--auto"></a>
### Nested Schema for `tools.mcp_toolset.configs.permission_policy.auto`




<a id="nestedatt--tools--mcp_toolset--default_config"></a>
### Nested Schema for `tools.mcp_toolset.default_config`

Read-Only:

- `enabled` (Boolean)
- `permission_policy` (Attributes) Permission policy for tool execution. (see [below for nested schema](#nestedatt--tools--mcp_toolset--default_config--permission_policy))

<a id="nestedatt--tools--mcp_toolset--default_config--permission_policy"></a>
### Nested Schema for `tools.mcp_toolset.default_config.permission_policy`

Read-Only:

- `always_allow` (Attributes) (see [below for nested schema](#nestedatt--tools--mcp_toolset--default_config--permission_policy--always_allow))
- `always_ask` (Attributes) (see [below for nested schema](#nestedatt--tools--mcp_toolset--default_config--permission_policy--always_ask))
- `auto` (Attributes) (see [below for nested schema](#nestedatt--tools--mcp_toolset--default_config--permission_policy--auto))

<a id="nestedatt--tools--mcp_toolset--default_config--permission_policy--always_allow"></a>
### Nested Schema for `tools.mcp_toolset.default_config.permission_policy.always_allow`


<a id="nestedatt--tools--mcp_toolset--default_config--permission_policy--always_ask"></a>
### Nested Schema for `tools.mcp_toolset.default_config.permission_policy.always_ask`


<a id="nestedatt--tools--mcp_toolset--default_config--permission_policy--auto"></a>
### Nested Schema for `tools.mcp_toolset.default_config.permission_policy.auto`
