---
# generated by https://github.com/hashicorp/terraform-plugin-docs
page_title: "anthropic_beta_agents Data Source - Anthropic"
subcategory: ""
description: |-
  
---

# anthropic_beta_agents (Data Source)





<!-- schema generated by tfplugindocs -->
## Schema

### Optional

- `betas` (List of String) Values to send in the `anthropic-beta` header, in addition to `managed-agents-2026-04-01` (always sent) and the provider's `betas`.
- `created_at_gte` (String) Return agents created at or after this time (inclusive).
- `created_at_lte` (String) Return agents created at or before this time (inclusive).
- `include_archived` (Boolean) Include archived agents in results. Defaults to `false`.
- `max_items` (Number) Maximum number of items to fetch. If unset or 0, all items are fetched.
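
The optional arguments can be combined as in this minimal sketch. It assumes the provider is already configured and that the time filters accept RFC 3339 timestamps, the format used by `created_at`. The label `recent` and all values are illustrative.

```terraform
# Fetch up to 50 agents created in the first half of 2026, archived ones included.
data "anthropic_beta_agents" "recent" {
  # Assumption: both bounds are RFC 3339 strings. Both are inclusive.
  created_at_gte = "2026-01-01T00:00:00Z"
  created_at_lte = "2026-06-30T23:59:59Z"

  include_archived = true
  max_items        = 50 # omit or set to 0 to fetch every item
}
```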

### Read-Only

- `items` (Attributes List) The agents returned by the data source. (see [below for nested schema](#nestedatt--items))

<a id="nestedatt--items"></a>
### Nested Schema for `items`

Read-Only:

- `archived_at` (String) When the agent was archived. Null if not archived.
- `created_at` (String) When the agent was created, as an RFC 3339 timestamp.
- `description` (String)
- `execution_identity` (Attributes) Execution principal for runs of this agent. Always present; `{"type": "service_account"}` when runs carry no customer-named principal. (see [below for nested schema](#nestedatt--items--execution_identity))
- `id` (String)
- `mcp_servers` (Attributes List) (see [below for nested schema](#nestedatt--items--mcp_servers))
- `metadata` (Map of String)
- `model` (Attributes) Model identifier and configuration. (see [below for nested schema](#nestedatt--items--model))
- `multiagent` (Attributes) Multiagent orchestration configuration. Null when the agent is single-threaded. (see [below for nested schema](#nestedatt--items--multiagent))
- `name` (String)
- `skills` (Attributes List) (see [below for nested schema](#nestedatt--items--skills))
- `system` (String)
- `tools` (Attributes List) (see [below for nested schema](#nestedatt--items--tools))
- `updated_at` (String) When the agent was last updated, as an RFC 3339 timestamp.
- `version` (Number) The agent's current version. Starts at 1 and increments when the agent is modified.
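
As one way to consume `items`, the sketch below separates active from archived agents using `archived_at`. The data source label and output names are hypothetical.

```terraform
data "anthropic_beta_agents" "all" {
  include_archived = true
}

# Hypothetical output: active agents keyed by ID.
output "active_agents" {
  value = {
    for agent in data.anthropic_beta_agents.all.items :
    agent.id => { name = agent.name, version = agent.version }
    if agent.archived_at == null
  }
}

# Hypothetical output: IDs of archived agents.
output "archived_agent_ids" {
  value = [
    for agent in data.anthropic_beta_agents.all.items :
    agent.id if agent.archived_at != null
  ]
}
```

The map is keyed by `id` rather than `name` because nothing in this schema says names are unique, and duplicate keys make an object `for` expression fail.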

<a id="nestedatt--items--execution_identity"></a>
### Nested Schema for `items.execution_identity`

Read-Only:

- `aws_role` (Attributes) (see [below for nested schema](#nestedatt--items--execution_identity--aws_role))
- `service_account` (Attributes) (see [below for nested schema](#nestedatt--items--execution_identity--service_account))

<a id="nestedatt--items--execution_identity--aws_role"></a>
### Nested Schema for `items.execution_identity.aws_role`

Read-Only:

- `role_arn` (String) The IAM role's ARN.
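
A minimal sketch that collects role ARNs, assuming exactly one of `aws_role` and `service_account` is non-null for each agent. The label and output name are hypothetical.

```terraform
data "anthropic_beta_agents" "all" {}

# Hypothetical output: role ARN per agent, for agents that run as an IAM role.
output "agent_role_arns" {
  value = {
    for agent in data.anthropic_beta_agents.all.items :
    agent.id => agent.execution_identity.aws_role.role_arn
    # Assumption: aws_role is null when the agent runs as a service account.
    if agent.execution_identity.aws_role != null
  }
}
```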


<a id="nestedatt--items--execution_identity--service_account"></a>
### Nested Schema for `items.execution_identity.service_account`



<a id="nestedatt--items--mcp_servers"></a>
### Nested Schema for `items.mcp_servers`

Read-Only:

- `url` (Attributes) (see [below for nested schema](#nestedatt--items--mcp_servers--url))

<a id="nestedatt--items--mcp_servers--url"></a>
### Nested Schema for `items.mcp_servers.url`

Read-Only:

- `name` (String)
- `url` (String, Sensitive)
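
Because `url` is sensitive, a root module output that exposes it must be marked sensitive too. The sketch below shows this; the output name is hypothetical.

```terraform
data "anthropic_beta_agents" "all" {}

# Hypothetical output: MCP server name and URL pairs per agent.
output "mcp_servers" {
  sensitive = true # required because url is a sensitive attribute
  value = {
    for agent in data.anthropic_beta_agents.all.items :
    agent.id => [for server in agent.mcp_servers : server.url]
  }
}
```

Marking the output sensitive hides it in CLI output, but the values are still stored in state.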



<a id="nestedatt--items--model"></a>
### Nested Schema for `items.model`

Read-Only:

- `effort` (Attributes) How hard Claude works on each inference call. One of `low`, `medium`, `high`, `xhigh`, `max`. Always present; resolved to the per-model default at save time when not supplied. (see [below for nested schema](#nestedatt--items--model--effort))
- `id` (String) The model that powers the agent. See [models](https://docs.anthropic.com/en/docs/models-overview) for additional details and options.
- `inference_geo` (String) Geographic region for model inference. When unset, requests fall back to the workspace's `default_inference_geo`.
- `speed` (String) Inference speed mode. `fast` generates output tokens significantly faster at premium pricing. Defaults to `standard`. Not all models support `fast`; invalid combinations are rejected at create time. Available values: `standard`, `fast`.
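
For example, this sketch reports which agents use the premium `fast` mode and where they run. The output name is hypothetical.

```terraform
data "anthropic_beta_agents" "all" {}

# Hypothetical output: model and region for agents in fast mode.
output "fast_agents" {
  value = {
    for agent in data.anthropic_beta_agents.all.items :
    agent.id => {
      model = agent.model.id
      # When unset, requests fall through to the workspace's default_inference_geo.
      geo = agent.model.inference_geo
    }
    if agent.model.speed == "fast"
  }
}
```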

<a id="nestedatt--items--model--effort"></a>
### Nested Schema for `items.model.effort`

Read-Only:

- `high` (Attributes) (see [below for nested schema](#nestedatt--items--model--effort--high))
- `low` (Attributes) (see [below for nested schema](#nestedatt--items--model--effort--low))
- `max` (Attributes) (see [below for nested schema](#nestedatt--items--model--effort--max))
- `medium` (Attributes) (see [below for nested schema](#nestedatt--items--model--effort--medium))
- `xhigh` (Attributes) (see [below for nested schema](#nestedatt--items--model--effort--xhigh))
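
The effort level is exposed as a set of empty nested attributes rather than as a string. A minimal sketch for recovering the level name, assuming only the selected attribute is non-null (the output name is hypothetical):

```terraform
data "anthropic_beta_agents" "all" {}

# Hypothetical output: effort level name per agent.
output "agent_effort" {
  value = {
    for agent in data.anthropic_beta_agents.all.items :
    # Assumption: exactly one level is non-null; one() fails if several are.
    agent.id => one([
      for level, selected in agent.model.effort : level if selected != null
    ])
  }
}
```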

<a id="nestedatt--items--model--effort--high"></a>
### Nested Schema for `items.model.effort.high`


<a id="nestedatt--items--model--effort--low"></a>
### Nested Schema for `items.model.effort.low`


<a id="nestedatt--items--model--effort--max"></a>
### Nested Schema for `items.model.effort.max`


<a id="nestedatt--items--model--effort--medium"></a>
### Nested Schema for `items.model.effort.medium`


<a id="nestedatt--items--model--effort--xhigh"></a>
### Nested Schema for `items.model.effort.xhigh`




<a id="nestedatt--items--multiagent"></a>
### Nested Schema for `items.multiagent`

Read-Only:

- `coordinator` (Attributes) (see [below for nested schema](#nestedatt--items--multiagent--coordinator))
- `multiagent_20261001` (Attributes) (see [below for nested schema](#nestedatt--items--multiagent--multiagent_20261001))

<a id="nestedatt--items--multiagent--coordinator"></a>
### Nested Schema for `items.multiagent.coordinator`

Read-Only:

- `agents` (Attributes List) Agents the coordinator may spawn as session threads, each resolved to a specific version. (see [below for nested schema](#nestedatt--items--multiagent--coordinator--agents))

<a id="nestedatt--items--multiagent--coordinator--agents"></a>
### Nested Schema for `items.multiagent.coordinator.agents`

Read-Only:

- `advisor` (Attributes) (see [below for nested schema](#nestedatt--items--multiagent--coordinator--agents--advisor))
- `agent` (Attributes) (see [below for nested schema](#nestedatt--items--multiagent--coordinator--agents--agent))
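
The sketch below lists the versioned agents each coordinator may spawn. It assumes each list entry sets either `advisor` or `agent` and leaves the other null. The output name and the `id@version` format are illustrative.

```terraform
data "anthropic_beta_agents" "all" {}

# Hypothetical output: spawnable agents per coordinator, as "id@version".
output "coordinator_members" {
  value = {
    for agent in data.anthropic_beta_agents.all.items :
    agent.id => [
      for member in agent.multiagent.coordinator.agents :
      "${member.agent.id}@${member.agent.version}"
      if member.agent != null # skips advisor entries
    ]
    # try() covers single-threaded agents, where multiagent itself is null.
    if try(agent.multiagent.coordinator, null) != null
  }
}
```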

<a id="nestedatt--items--multiagent--coordinator--agents--advisor"></a>
### Nested Schema for `items.multiagent.coordinator.agents.advisor`

Read-Only:

- `model` (String) The advisor model ID.


<a id="nestedatt--items--multiagent--coordinator--agents--agent"></a>
### Nested Schema for `items.multiagent.coordinator.agents.agent`

Read-Only:

- `id` (String)
- `version` (Number)




<a id="nestedatt--items--multiagent--multiagent_20261001"></a>
### Nested Schema for `items.multiagent.multiagent_20261001`

Read-Only:

- `advisor` (Attributes) Whether the session's primary thread can consult an advisor model. (see [below for nested schema](#nestedatt--items--multiagent--multiagent_20261001--advisor))
- `subagents` (Attributes) Whether the agent can spawn session threads. (see [below for nested schema](#nestedatt--items--multiagent--multiagent_20261001--subagents))
- `workflows` (Attributes) Whether the agent can start workflow runs. (see [below for nested schema](#nestedatt--items--multiagent--multiagent_20261001--workflows))
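
Each of these attributes has `enabled` and `disabled` variants, so they can be reduced to booleans. A minimal sketch, assuming `enabled` is non-null only when the feature is on (the output name is hypothetical):

```terraform
data "anthropic_beta_agents" "all" {}

# Hypothetical output: advisor/subagents/workflows flags per agent.
output "multiagent_features" {
  value = {
    for agent in data.anthropic_beta_agents.all.items :
    agent.id => {
      for feature, setting in agent.multiagent.multiagent_20261001 :
      # Assumption: enabled is null when the feature is disabled.
      feature => try(setting.enabled, null) != null
    }
    if try(agent.multiagent.multiagent_20261001, null) != null
  }
}
```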

<a id="nestedatt--items--multiagent--multiagent_20261001--advisor"></a>
### Nested Schema for `items.multiagent.multiagent_20261001.advisor`

Read-Only:

- `disabled` (Attributes) (see [below for nested schema](#nestedatt--items--multiagent--multiagent_20261001--advisor--disabled))
- `enabled` (Attributes) (see [below for nested schema](#nestedatt--items--multiagent--multiagent_20261001--advisor--enabled))

<a id="nestedatt--items--multiagent--multiagent_20261001--advisor--disabled"></a>
### Nested Schema for `items.multiagent.multiagent_20261001.advisor.disabled`


<a id="nestedatt--items--multiagent--multiagent_20261001--advisor--enabled"></a>
### Nested Schema for `items.multiagent.multiagent_20261001.advisor.enabled`

Read-Only:

- `model` (String) The advisor model ID.



<a id="nestedatt--items--multiagent--multiagent_20261001--subagents"></a>
### Nested Schema for `items.multiagent.multiagent_20261001.subagents`

Read-Only:

- `disabled` (Attributes) (see [below for nested schema](#nestedatt--items--multiagent--multiagent_20261001--subagents--disabled))
- `enabled` (Attributes) (see [below for nested schema](#nestedatt--items--multiagent--multiagent_20261001--subagents--enabled))

<a id="nestedatt--items--multiagent--multiagent_20261001--subagents--disabled"></a>
### Nested Schema for `items.multiagent.multiagent_20261001.subagents.disabled`


<a id="nestedatt--items--multiagent--multiagent_20261001--subagents--enabled"></a>
### Nested Schema for `items.multiagent.multiagent_20261001.subagents.enabled`

Read-Only:

- `inline_agents` (Attributes) Whether the agent can define inline agents, which are not saved, when it spawns session threads. (see [below for nested schema](#nestedatt--items--multiagent--multiagent_20261001--subagents--enabled--inline_agents))
- `predefined_agents` (Attributes List) Saved agents that this agent can spawn as session threads, each resolved to a specific version. (see [below for nested schema](#nestedatt--items--multiagent--multiagent_20261001--subagents--enabled--predefined_agents))
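
Since each predefined agent is resolved to a specific version, it can lag behind the agent's current `version`. This sketch finds such entries, assuming the referenced agents appear in the same result set. The local and output names are hypothetical.

```terraform
data "anthropic_beta_agents" "all" {}

locals {
  # Hypothetical lookup table: current version per agent ID.
  current_version = {
    for agent in data.anthropic_beta_agents.all.items : agent.id => agent.version
  }
}

# Hypothetical output: subagent references older than the current version.
output "outdated_subagents" {
  value = flatten([
    for agent in data.anthropic_beta_agents.all.items : try([
      for ref in agent.multiagent.multiagent_20261001.subagents.enabled.predefined_agents :
      { parent = agent.id, subagent = ref.id, version = ref.version }
      # IDs missing from the result set default to their own version and are skipped.
      if ref.version < lookup(local.current_version, ref.id, ref.version)
    ], []) # any null along the path yields an empty list
  ])
}
```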

<a id="nestedatt--items--multiagent--multiagent_20261001--subagents--enabled--inline_agents"></a>
### Nested Schema for `items.multiagent.multiagent_20261001.subagents.enabled.inline_agents`

Read-Only:

- `disabled` (Attributes) (see [below for nested schema](#nestedatt--items--multiagent--multiagent_20261001--subagents--enabled--inline_agents--disabled))
- `enabled` (Attributes) (see [below for nested schema](#nestedatt--items--multiagent--multiagent_20261001--subagents--enabled--inline_agents--enabled))

<a id="nestedatt--items--multiagent--multiagent_20261001--subagents--enabled--inline_agents--disabled"></a>
### Nested Schema for `items.multiagent.multiagent_20261001.subagents.enabled.inline_agents.disabled`


<a id="nestedatt--items--multiagent--multiagent_20261001--subagents--enabled--inline_agents--enabled"></a>
### Nested Schema for `items.multiagent.multiagent_20261001.subagents.enabled.inline_agents.enabled`



<a id="nestedatt--items--multiagent--multiagent_20261001--subagents--enabled--predefined_agents"></a>
### Nested Schema for `items.multiagent.multiagent_20261001.subagents.enabled.predefined_agents`

Read-Only:

- `id` (String)
- `version` (Number)




<a id="nestedatt--items--multiagent--multiagent_20261001--workflows"></a>
### Nested Schema for `items.multiagent.multiagent_20261001.workflows`

Read-Only:

- `disabled` (Attributes) (see [below for nested schema](#nestedatt--items--multiagent--multiagent_20261001--workflows--disabled))
- `enabled` (Attributes) (see [below for nested schema](#nestedatt--items--multiagent--multiagent_20261001--workflows--enabled))

<a id="nestedatt--items--multiagent--multiagent_20261001--workflows--disabled"></a>
### Nested Schema for `items.multiagent.multiagent_20261001.workflows.disabled`


<a id="nestedatt--items--multiagent--multiagent_20261001--workflows--enabled"></a>
### Nested Schema for `items.multiagent.multiagent_20261001.workflows.enabled`

Read-Only:

- `inline_agents` (Attributes) Whether a run's plan can define inline agents, which are not saved. (see [below for nested schema](#nestedatt--items--multiagent--multiagent_20261001--workflows--enabled--inline_agents))
- `predefined_agents` (Attributes List) Saved agents that a run's plan can use, each resolved to a specific version. (see [below for nested schema](#nestedatt--items--multiagent--multiagent_20261001--workflows--enabled--predefined_agents))
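
To find agents whose workflow plans may define unsaved inline agents, a sketch like this could be used, assuming `inline_agents.enabled` is non-null only when they are allowed (the output name is hypothetical):

```terraform
data "anthropic_beta_agents" "all" {}

# Hypothetical output: IDs of agents whose workflows allow inline agents.
output "inline_workflow_agents" {
  value = [
    for agent in data.anthropic_beta_agents.all.items : agent.id
    # try() returns null when any attribute along the path is null.
    if try(agent.multiagent.multiagent_20261001.workflows.enabled.inline_agents.enabled, null) != null
  ]
}
```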

<a id="nestedatt--items--multiagent--multiagent_20261001--workflows--enabled--inline_agents"></a>
### Nested Schema for `items.multiagent.multiagent_20261001.workflows.enabled.inline_agents`

Read-Only:

- `disabled` (Attributes) (see [below for nested schema](#nestedatt--items--multiagent--multiagent_20261001--workflows--enabled--inline_agents--disabled))
- `enabled` (Attributes) (see [below for nested schema](#nestedatt--items--multiagent--multiagent_20261001--workflows--enabled--inline_agents--enabled))

<a id="nestedatt--items--multiagent--multiagent_20261001--workflows--enabled--inline_agents--disabled"></a>
### Nested Schema for `items.multiagent.multiagent_20261001.workflows.enabled.inline_agents.disabled`


<a id="nestedatt--items--multiagent--multiagent_20261001--workflows--enabled--inline_agents--enabled"></a>
### Nested Schema for `items.multiagent.multiagent_20261001.workflows.enabled.inline_agents.enabled`



<a id="nestedatt--items--multiagent--multiagent_20261001--workflows--enabled--predefined_agents"></a>
### Nested Schema for `items.multiagent.multiagent_20261001.workflows.enabled.predefined_agents`

Read-Only:

- `id` (String)
- `version` (Number)






<a id="nestedatt--items--skills"></a>
### Nested Schema for `items.skills`

Read-Only:

- `anthropic` (Attributes) (see [below for nested schema](#nestedatt--items--skills--anthropic))
- `custom` (Attributes) (see [below for nested schema](#nestedatt--items--skills--custom))
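
Both variants share the `skill_id` and `version` fields, so they can be merged into one list tagged by source. A minimal sketch, assuming each entry sets one variant and leaves the other null; the `source` key and output name are hypothetical.

```terraform
data "anthropic_beta_agents" "all" {}

# Hypothetical output: skills per agent, tagged "anthropic" or "custom".
output "agent_skills" {
  value = {
    for agent in data.anthropic_beta_agents.all.items :
    agent.id => try(flatten([
      for skill in agent.skills : [
        # Assumption: the unused variant is null.
        for source, ref in skill : merge(ref, { source = source }) if ref != null
      ]
    ]), []) # falls back to an empty list if skills is null
  }
}
```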

<a id="nestedatt--items--skills--anthropic"></a>
### Nested Schema for `items.skills.anthropic`

Read-Only:

- `skill_id` (String)
- `version` (String)


<a id="nestedatt--items--skills--custom"></a>
### Nested Schema for `items.skills.custom`

Read-Only:

- `skill_id` (String)
- `version` (String)



<a id="nestedatt--items--tools"></a>
### Nested Schema for `items.tools`

Read-Only:

- `agent_toolset_20260401` (Attributes) (see [below for nested schema](#nestedatt--items--tools--agent_toolset_20260401))
- `custom` (Attributes) (see [below for nested schema](#nestedatt--items--tools--custom))
- `mcp_toolset` (Attributes) (see [below for nested schema](#nestedatt--items--tools--mcp_toolset))
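
As a quick inventory, this sketch lists which kinds of tools each agent has, assuming each entry in `tools` sets exactly one of the three variants. The output name is hypothetical.

```terraform
data "anthropic_beta_agents" "all" {}

# Hypothetical output: distinct tool kinds per agent.
output "agent_tool_kinds" {
  value = {
    for agent in data.anthropic_beta_agents.all.items :
    agent.id => try(distinct(flatten([
      for tool in agent.tools : [
        # Assumption: unused variants are null.
        for kind, config in tool : kind if config != null
      ]
    ])), [])
  }
}
```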

<a id="nestedatt--items--tools--agent_toolset_20260401"></a>
### Nested Schema for `items.tools.agent_toolset_20260401`

Read-Only:

- `configs` (Attributes List) (see [below for nested schema](#nestedatt--items--tools--agent_toolset_20260401--configs))
- `default_config` (Attributes) Resolved default configuration for agent tools. (see [below for nested schema](#nestedatt--items--tools--agent_toolset_20260401--default_config))

<a id="nestedatt--items--tools--agent_toolset_20260401--configs"></a>
### Nested Schema for `items.tools.agent_toolset_20260401.configs`

Read-Only:

- `bash` (Attributes) (see [below for nested schema](#nestedatt--items--tools--agent_toolset_20260401--configs--bash))
- `edit` (Attributes) (see [below for nested schema](#nestedatt--items--tools--agent_toolset_20260401--configs--edit))
- `glob` (Attributes) (see [below for nested schema](#nestedatt--items--tools--agent_toolset_20260401--configs--glob))
- `grep` (Attributes) (see [below for nested schema](#nestedatt--items--tools--agent_toolset_20260401--configs--grep))
- `read` (Attributes) (see [below for nested schema](#nestedatt--items--tools--agent_toolset_20260401--configs--read))
- `web_fetch` (Attributes) (see [below for nested schema](#nestedatt--items--tools--agent_toolset_20260401--configs--web_fetch))
- `web_search` (Attributes) (see [below for nested schema](#nestedatt--items--tools--agent_toolset_20260401--configs--web_search))
- `write` (Attributes) (see [below for nested schema](#nestedatt--items--tools--agent_toolset_20260401--configs--write))

<a id="nestedatt--items--tools--agent_toolset_20260401--configs--bash"></a>
### Nested Schema for `items.tools.agent_toolset_20260401.configs.bash`

Read-Only:

- `enabled` (Boolean)
- `permission_policy` (Attributes) Permission policy for tool execution. (see [below for nested schema](#nestedatt--items--tools--agent_toolset_20260401--configs--bash--permission_policy))

<a id="nestedatt--items--tools--agent_toolset_20260401--configs--bash--permission_policy"></a>
### Nested Schema for `items.tools.agent_toolset_20260401.configs.bash.permission_policy`

Read-Only:

- `always_allow` (Attributes) (see [below for nested schema](#nestedatt--items--tools--agent_toolset_20260401--configs--bash--permission_policy--always_allow))
- `always_ask` (Attributes) (see [below for nested schema](#nestedatt--items--tools--agent_toolset_20260401--configs--bash--permission_policy--always_ask))
- `auto` (Attributes) (see [below for nested schema](#nestedatt--items--tools--agent_toolset_20260401--configs--bash--permission_policy--auto))
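
The sketch below reads the `bash` permission policy by name, assuming only the active policy attribute is non-null. It looks only at explicit `configs` entries; agents without one presumably fall under `default_config`, which it does not inspect. The output name is hypothetical.

```terraform
data "anthropic_beta_agents" "all" {}

# Hypothetical output: explicit bash settings per agent.
output "bash_policies" {
  value = {
    for agent in data.anthropic_beta_agents.all.items :
    agent.id => try(flatten([
      for tool in agent.tools : try([
        for config in tool.agent_toolset_20260401.configs : {
          enabled = config.bash.enabled
          # Assumption: exactly one policy attribute is non-null.
          policy = one([
            for name, set in config.bash.permission_policy : name if set != null
          ])
        } if config.bash != null
      ], []) # entries that are not the agent toolset yield nothing
    ]), [])
  }
}
```

The other tools in `configs` expose the same `enabled` and `permission_policy` attributes, so the same pattern applies to them.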

<a id="nestedatt--items--tools--agent_toolset_20260401--configs--bash--permission_policy--always_allow"></a>
### Nested Schema for `items.tools.agent_toolset_20260401.configs.bash.permission_policy.always_allow`


<a id="nestedatt--items--tools--agent_toolset_20260401--configs--bash--permission_policy--always_ask"></a>
### Nested Schema for `items.tools.agent_toolset_20260401.configs.bash.permission_policy.always_ask`


<a id="nestedatt--items--tools--agent_toolset_20260401--configs--bash--permission_policy--auto"></a>
### Nested Schema for `items.tools.agent_toolset_20260401.configs.bash.permission_policy.auto`




<a id="nestedatt--items--tools--agent_toolset_20260401--configs--edit"></a>
### Nested Schema for `items.tools.agent_toolset_20260401.configs.edit`

Read-Only:

- `enabled` (Boolean)
- `permission_policy` (Attributes) Permission policy for tool execution. (see [below for nested schema](#nestedatt--items--tools--agent_toolset_20260401--configs--edit--permission_policy))

<a id="nestedatt--items--tools--agent_toolset_20260401--configs--edit--permission_policy"></a>
### Nested Schema for `items.tools.agent_toolset_20260401.configs.edit.permission_policy`

Read-Only:

- `always_allow` (Attributes) (see [below for nested schema](#nestedatt--items--tools--agent_toolset_20260401--configs--edit--permission_policy--always_allow))
- `always_ask` (Attributes) (see [below for nested schema](#nestedatt--items--tools--agent_toolset_20260401--configs--edit--permission_policy--always_ask))
- `auto` (Attributes) (see [below for nested schema](#nestedatt--items--tools--agent_toolset_20260401--configs--edit--permission_policy--auto))

<a id="nestedatt--items--tools--agent_toolset_20260401--configs--edit--permission_policy--always_allow"></a>
### Nested Schema for `items.tools.agent_toolset_20260401.configs.edit.permission_policy.always_allow`


<a id="nestedatt--items--tools--agent_toolset_20260401--configs--edit--permission_policy--always_ask"></a>
### Nested Schema for `items.tools.agent_toolset_20260401.configs.edit.permission_policy.always_ask`


<a id="nestedatt--items--tools--agent_toolset_20260401--configs--edit--permission_policy--auto"></a>
### Nested Schema for `items.tools.agent_toolset_20260401.configs.edit.permission_policy.auto`




<a id="nestedatt--items--tools--agent_toolset_20260401--configs--glob"></a>
### Nested Schema for `items.tools.agent_toolset_20260401.configs.glob`

Read-Only:

- `enabled` (Boolean)
- `permission_policy` (Attributes) Permission policy for tool execution. (see [below for nested schema](#nestedatt--items--tools--agent_toolset_20260401--configs--glob--permission_policy))

<a id="nestedatt--items--tools--agent_toolset_20260401--configs--glob--permission_policy"></a>
### Nested Schema for `items.tools.agent_toolset_20260401.configs.glob.permission_policy`

Read-Only:

- `always_allow` (Attributes) (see [below for nested schema](#nestedatt--items--tools--agent_toolset_20260401--configs--glob--permission_policy--always_allow))
- `always_ask` (Attributes) (see [below for nested schema](#nestedatt--items--tools--agent_toolset_20260401--configs--glob--permission_policy--always_ask))
- `auto` (Attributes) (see [below for nested schema](#nestedatt--items--tools--agent_toolset_20260401--configs--glob--permission_policy--auto))

<a id="nestedatt--items--tools--agent_toolset_20260401--configs--glob--permission_policy--always_allow"></a>
### Nested Schema for `items.tools.agent_toolset_20260401.configs.glob.permission_policy.always_allow`


<a id="nestedatt--items--tools--agent_toolset_20260401--configs--glob--permission_policy--always_ask"></a>
### Nested Schema for `items.tools.agent_toolset_20260401.configs.glob.permission_policy.always_ask`


<a id="nestedatt--items--tools--agent_toolset_20260401--configs--glob--permission_policy--auto"></a>
### Nested Schema for `items.tools.agent_toolset_20260401.configs.glob.permission_policy.auto`




<a id="nestedatt--items--tools--agent_toolset_20260401--configs--grep"></a>
### Nested Schema for `items.tools.agent_toolset_20260401.configs.grep`

Read-Only:

- `enabled` (Boolean)
- `permission_policy` (Attributes) Permission policy for tool execution. (see [below for nested schema](#nestedatt--items--tools--agent_toolset_20260401--configs--grep--permission_policy))

<a id="nestedatt--items--tools--agent_toolset_20260401--configs--grep--permission_policy"></a>
### Nested Schema for `items.tools.agent_toolset_20260401.configs.grep.permission_policy`

Read-Only:

- `always_allow` (Attributes) (see [below for nested schema](#nestedatt--items--tools--agent_toolset_20260401--configs--grep--permission_policy--always_allow))
- `always_ask` (Attributes) (see [below for nested schema](#nestedatt--items--tools--agent_toolset_20260401--configs--grep--permission_policy--always_ask))
- `auto` (Attributes) (see [below for nested schema](#nestedatt--items--tools--agent_toolset_20260401--configs--grep--permission_policy--auto))

<a id="nestedatt--items--tools--agent_toolset_20260401--configs--grep--permission_policy--always_allow"></a>
### Nested Schema for `items.tools.agent_toolset_20260401.configs.grep.permission_policy.always_allow`


<a id="nestedatt--items--tools--agent_toolset_20260401--configs--grep--permission_policy--always_ask"></a>
### Nested Schema for `items.tools.agent_toolset_20260401.configs.grep.permission_policy.always_ask`


<a id="nestedatt--items--tools--agent_toolset_20260401--configs--grep--permission_policy--auto"></a>
### Nested Schema for `items.tools.agent_toolset_20260401.configs.grep.permission_policy.auto`




<a id="nestedatt--items--tools--agent_toolset_20260401--configs--read"></a>
### Nested Schema for `items.tools.agent_toolset_20260401.configs.read`

Read-Only:

- `enabled` (Boolean)
- `permission_policy` (Attributes) Permission policy for tool execution. (see [below for nested schema](#nestedatt--items--tools--agent_toolset_20260401--configs--read--permission_policy))

<a id="nestedatt--items--tools--agent_toolset_20260401--configs--read--permission_policy"></a>
### Nested Schema for `items.tools.agent_toolset_20260401.configs.read.permission_policy`

Read-Only:

- `always_allow` (Attributes) (see [below for nested schema](#nestedatt--items--tools--agent_toolset_20260401--configs--read--permission_policy--always_allow))
- `always_ask` (Attributes) (see [below for nested schema](#nestedatt--items--tools--agent_toolset_20260401--configs--read--permission_policy--always_ask))
- `auto` (Attributes) (see [below for nested schema](#nestedatt--items--tools--agent_toolset_20260401--configs--read--permission_policy--auto))

<a id="nestedatt--items--tools--agent_toolset_20260401--configs--read--permission_policy--always_allow"></a>
### Nested Schema for `items.tools.agent_toolset_20260401.configs.read.permission_policy.always_allow`


<a id="nestedatt--items--tools--agent_toolset_20260401--configs--read--permission_policy--always_ask"></a>
### Nested Schema for `items.tools.agent_toolset_20260401.configs.read.permission_policy.always_ask`


<a id="nestedatt--items--tools--agent_toolset_20260401--configs--read--permission_policy--auto"></a>
### Nested Schema for `items.tools.agent_toolset_20260401.configs.read.permission_policy.auto`




<a id="nestedatt--items--tools--agent_toolset_20260401--configs--web_fetch"></a>
### Nested Schema for `items.tools.agent_toolset_20260401.configs.web_fetch`

Read-Only:

- `allowed_domains` (List of String)
- `blocked_domains` (List of String)
- `enabled` (Boolean)
- `max_content_tokens` (Number)
- `permission_policy` (Attributes) Permission policy for tool execution. (see [below for nested schema](#nestedatt--items--tools--agent_toolset_20260401--configs--web_fetch--permission_policy))
- `url_sources` (Attributes) Which sources contribute URLs the tool may fetch, always in the object form. Null when not set, which allows every source. (see [below for nested schema](#nestedatt--items--tools--agent_toolset_20260401--configs--web_fetch--url_sources))
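
A minimal sketch that summarizes the `web_fetch` restrictions per agent, assuming `configs` entries for other tools leave `web_fetch` null. The output name and the `all_sources_allowed` key are hypothetical.

```terraform
data "anthropic_beta_agents" "all" {}

# Hypothetical output: web_fetch domain rules per agent.
output "web_fetch_rules" {
  value = {
    for agent in data.anthropic_beta_agents.all.items :
    agent.id => try(flatten([
      for tool in agent.tools : try([
        for config in tool.agent_toolset_20260401.configs : {
          allowed_domains = config.web_fetch.allowed_domains
          blocked_domains = config.web_fetch.blocked_domains
          # True only when url_sources is unset, which allows every source.
          all_sources_allowed = config.web_fetch.url_sources == null
        } if config.web_fetch != null
      ], [])
    ]), [])
  }
}
```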

<a id="nestedatt--items--tools--agent_toolset_20260401--configs--web_fetch--permission_policy"></a>
### Nested Schema for `items.tools.agent_toolset_20260401.configs.web_fetch.permission_policy`

Read-Only:

- `always_allow` (Attributes) (see [below for nested schema](#nestedatt--items--tools--agent_toolset_20260401--configs--web_fetch--permission_policy--always_allow))
- `always_ask` (Attributes) (see [below for nested schema](#nestedatt--items--tools--agent_toolset_20260401--configs--web_fetch--permission_policy--always_ask))
- `auto` (Attributes) (see [below for nested schema](#nestedatt--items--tools--agent_toolset_20260401--configs--web_fetch--permission_policy--auto))

<a id="nestedatt--items--tools--agent_toolset_20260401--configs--web_fetch--permission_policy--always_allow"></a>
### Nested Schema for `items.tools.agent_toolset_20260401.configs.web_fetch.permission_policy.always_allow`


<a id="nestedatt--items--tools--agent_toolset_20260401--configs--web_fetch--permission_policy--always_ask"></a>
### Nested Schema for `items.tools.agent_toolset_20260401.configs.web_fetch.permission_policy.always_ask`


<a id="nestedatt--items--tools--agent_toolset_20260401--configs--web_fetch--permission_policy--auto"></a>
### Nested Schema for `items.tools.agent_toolset_20260401.configs.web_fetch.permission_policy.auto`



<a id="nestedatt--items--tools--agent_toolset_20260401--configs--web_fetch--url_sources"></a>
### Nested Schema for `items.tools.agent_toolset_20260401.configs.web_fetch.url_sources`

Read-Only:

- `client_tool_results` (Attributes) Which custom tools' results contribute URLs that may be fetched. Null when not set, which allows every custom tool's results. (see [below for nested schema](#nestedatt--items--tools--agent_toolset_20260401--configs--web_fetch--url_sources--client_tool_results))
- `server_tool_results` (Attributes) Which of the `web_search` and `web_fetch` tools' results contribute URLs that may be fetched. Null when not set, which allows both. (see [below for nested schema](#nestedatt--items--tools--agent_toolset_20260401--configs--web_fetch--url_sources--server_tool_results))
- `user_input` (Attributes) Whether URLs in the text of user messages may be fetched. Null when not set, which allows them. (see [below for nested schema](#nestedatt--items--tools--agent_toolset_20260401--configs--web_fetch--url_sources--user_input))
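
Because a null source (or a null `url_sources`) allows everything, it behaves like `all`. This sketch reports that effective mode for each source, assuming a non-null source sets exactly one mode attribute. The output name is hypothetical.

```terraform
data "anthropic_beta_agents" "all" {}

# Hypothetical output: effective mode per URL source, per agent.
output "url_source_modes" {
  value = {
    for agent in data.anthropic_beta_agents.all.items :
    agent.id => try(flatten([
      for tool in agent.tools : try([
        for config in tool.agent_toolset_20260401.configs : {
          for source in ["client_tool_results", "server_tool_results", "user_input"] :
          source => try(one([
            for mode, set in config.web_fetch.url_sources[source] : mode if set != null
          ]), "all") # null at either level is treated as "all"
        } if config.web_fetch != null
      ], [])
    ]), [])
  }
}
```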

<a id="nestedatt--items--tools--agent_toolset_20260401--configs--web_fetch--url_sources--client_tool_results"></a>
### Nested Schema for `items.tools.agent_toolset_20260401.configs.web_fetch.url_sources.client_tool_results`

Read-Only:

- `all` (Attributes) (see [below for nested schema](#nestedatt--items--tools--agent_toolset_20260401--configs--web_fetch--url_sources--client_tool_results--all))
- `except` (Attributes) (see [below for nested schema](#nestedatt--items--tools--agent_toolset_20260401--configs--web_fetch--url_sources--client_tool_results--except))
- `none` (Attributes) (see [below for nested schema](#nestedatt--items--tools--agent_toolset_20260401--configs--web_fetch--url_sources--client_tool_results--none))
- `only` (Attributes) (see [below for nested schema](#nestedatt--items--tools--agent_toolset_20260401--configs--web_fetch--url_sources--client_tool_results--only))
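
The four modes can be evaluated for a single custom tool as in this sketch, which assumes unused modes are null. The tool name `lookup_docs` and the local and output names are hypothetical.

```terraform
data "anthropic_beta_agents" "all" {}

locals {
  tool_name = "lookup_docs" # hypothetical custom tool; names are case-sensitive

  # One entry per web_fetch config, with its client_tool_results rule (or null).
  client_rules = flatten([
    for agent in data.anthropic_beta_agents.all.items : try([
      for tool in agent.tools : try([
        for config in tool.agent_toolset_20260401.configs : {
          agent_id = agent.id
          rule     = try(config.web_fetch.url_sources.client_tool_results, null)
        } if config.web_fetch != null
      ], [])
    ], [])
  ])
}

# Hypothetical output: agents that may fetch URLs found in this tool's results.
output "agents_trusting_tool" {
  value = [
    for entry in local.client_rules : entry.agent_id
    if(
      try(entry.rule.none, null) == null &&
      try(contains(entry.rule.only.tools[*].name, local.tool_name), true) &&
      !try(contains(entry.rule.except.tools[*].name, local.tool_name), false)
    )
  ]
}
```

A null rule and the `all` mode both pass all three conditions, which matches the default described for `client_tool_results`.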

<a id="nestedatt--items--tools--agent_toolset_20260401--configs--web_fetch--url_sources--client_tool_results--all"></a>
### Nested Schema for `items.tools.agent_toolset_20260401.configs.web_fetch.url_sources.client_tool_results.all`


<a id="nestedatt--items--tools--agent_toolset_20260401--configs--web_fetch--url_sources--client_tool_results--except"></a>
### Nested Schema for `items.tools.agent_toolset_20260401.configs.web_fetch.url_sources.client_tool_results.except`

Read-Only:

- `tools` (Attributes List) The tools whose results do not contribute. Between 1 and 128 entries, each with a unique name. An empty list is rejected; use `all` to include every tool's results. (see [below for nested schema](#nestedatt--items--tools--agent_toolset_20260401--configs--web_fetch--url_sources--client_tool_results--except--tools))

<a id="nestedatt--items--tools--agent_toolset_20260401--configs--web_fetch--url_sources--client_tool_results--except--tools"></a>
### Nested Schema for `items.tools.agent_toolset_20260401.configs.web_fetch.url_sources.client_tool_results.except.tools`

Read-Only:

- `name` (String) Name of the tool. Matched exactly (case-sensitive).



<a id="nestedatt--items--tools--agent_toolset_20260401--configs--web_fetch--url_sources--client_tool_results--none"></a>
### Nested Schema for `items.tools.agent_toolset_20260401.configs.web_fetch.url_sources.client_tool_results.none`


<a id="nestedatt--items--tools--agent_toolset_20260401--configs--web_fetch--url_sources--client_tool_results--only"></a>
### Nested Schema for `items.tools.agent_toolset_20260401.configs.web_fetch.url_sources.client_tool_results.only`

Read-Only:

- `tools` (Attributes List) The tools whose results contribute. Between 1 and 128 entries, each with a unique name. An empty list is rejected; use `none` to exclude every tool's results. (see [below for nested schema](#nestedatt--items--tools--agent_toolset_20260401--configs--web_fetch--url_sources--client_tool_results--only--tools))

<a id="nestedatt--items--tools--agent_toolset_20260401--configs--web_fetch--url_sources--client_tool_results--only--tools"></a>
### Nested Schema for `items.tools.agent_toolset_20260401.configs.web_fetch.url_sources.client_tool_results.only.tools`

Read-Only:

- `name` (String) Name of the tool. Matched exactly (case-sensitive).




<a id="nestedatt--items--tools--agent_toolset_20260401--configs--web_fetch--url_sources--server_tool_results"></a>
### Nested Schema for `items.tools.agent_toolset_20260401.configs.web_fetch.url_sources.server_tool_results`

Read-Only:

- `all` (Attributes) (see [below for nested schema](#nestedatt--items--tools--agent_toolset_20260401--configs--web_fetch--url_sources--server_tool_results--all))
- `except` (Attributes) (see [below for nested schema](#nestedatt--items--tools--agent_toolset_20260401--configs--web_fetch--url_sources--server_tool_results--except))
- `none` (Attributes) (see [below for nested schema](#nestedatt--items--tools--agent_toolset_20260401--configs--web_fetch--url_sources--server_tool_results--none))
- `only` (Attributes) (see [below for nested schema](#nestedatt--items--tools--agent_toolset_20260401--configs--web_fetch--url_sources--server_tool_results--only))

<a id="nestedatt--items--tools--agent_toolset_20260401--configs--web_fetch--url_sources--server_tool_results--all"></a>
### Nested Schema for `items.tools.agent_toolset_20260401.configs.web_fetch.url_sources.server_tool_results.all`


<a id="nestedatt--items--tools--agent_toolset_20260401--configs--web_fetch--url_sources--server_tool_results--except"></a>
### Nested Schema for `items.tools.agent_toolset_20260401.configs.web_fetch.url_sources.server_tool_results.except`

Read-Only:

- `tools` (Attributes List) The tools whose results do not contribute. Between 1 and 128 entries, each with a unique name. An empty list is rejected; use `all` to include every tool's results. (see [below for nested schema](#nestedatt--items--tools--agent_toolset_20260401--configs--web_fetch--url_sources--server_tool_results--except--tools))

<a id="nestedatt--items--tools--agent_toolset_20260401--configs--web_fetch--url_sources--server_tool_results--except--tools"></a>
### Nested Schema for `items.tools.agent_toolset_20260401.configs.web_fetch.url_sources.server_tool_results.except.tools`

Read-Only:

- `name` (String) Name of the tool. Matching is exact and case-sensitive.



<a id="nestedatt--items--tools--agent_toolset_20260401--configs--web_fetch--url_sources--server_tool_results--none"></a>
### Nested Schema for `items.tools.agent_toolset_20260401.configs.web_fetch.url_sources.server_tool_results.none`


<a id="nestedatt--items--tools--agent_toolset_20260401--configs--web_fetch--url_sources--server_tool_results--only"></a>
### Nested Schema for `items.tools.agent_toolset_20260401.configs.web_fetch.url_sources.server_tool_results.only`

Read-Only:

- `tools` (Attributes List) The tools whose results contribute. Contains between 1 and 128 entries, each with a unique name. An empty list is rejected; use `none` to exclude every tool's results. (see [below for nested schema](#nestedatt--items--tools--agent_toolset_20260401--configs--web_fetch--url_sources--server_tool_results--only--tools))

<a id="nestedatt--items--tools--agent_toolset_20260401--configs--web_fetch--url_sources--server_tool_results--only--tools"></a>
### Nested Schema for `items.tools.agent_toolset_20260401.configs.web_fetch.url_sources.server_tool_results.only.tools`

Read-Only:

- `name` (String) Name of the tool. Matching is exact and case-sensitive.




<a id="nestedatt--items--tools--agent_toolset_20260401--configs--web_fetch--url_sources--user_input"></a>
### Nested Schema for `items.tools.agent_toolset_20260401.configs.web_fetch.url_sources.user_input`

Read-Only:

- `all` (Attributes) (see [below for nested schema](#nestedatt--items--tools--agent_toolset_20260401--configs--web_fetch--url_sources--user_input--all))
- `none` (Attributes) (see [below for nested schema](#nestedatt--items--tools--agent_toolset_20260401--configs--web_fetch--url_sources--user_input--none))
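
Neither `all` nor `none` has nested attributes, so one way to read the setting is to test which of them is non-null. This sketch lists the agents that select `none`, assuming a configured provider and that the unselected variant is null. The output name is hypothetical.

```terraform
data "anthropic_beta_agents" "all" {}

# Hypothetical output: IDs of agents whose web_fetch user_input source is "none".
output "agents_with_user_input_none" {
  value = distinct(flatten([
    for agent in data.anthropic_beta_agents.all.items : [
      for tool in try(agent.tools[*], []) : [
        for cfg in try(tool.agent_toolset_20260401.configs[*], []) : agent.id
        # Assumption: an empty object means "selected", null means "not selected".
        if try(cfg.web_fetch.url_sources.user_input.none, null) != null
      ]
    ]
  ]))
}
```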

<a id="nestedatt--items--tools--agent_toolset_20260401--configs--web_fetch--url_sources--user_input--all"></a>
### Nested Schema for `items.tools.agent_toolset_20260401.configs.web_fetch.url_sources.user_input.all`


<a id="nestedatt--items--tools--agent_toolset_20260401--configs--web_fetch--url_sources--user_input--none"></a>
### Nested Schema for `items.tools.agent_toolset_20260401.configs.web_fetch.url_sources.user_input.none`





<a id="nestedatt--items--tools--agent_toolset_20260401--configs--web_search"></a>
### Nested Schema for `items.tools.agent_toolset_20260401.configs.web_search`

Read-Only:

- `allowed_domains` (List of String)
- `blocked_domains` (List of String)
- `enabled` (Boolean)
- `permission_policy` (Attributes) Permission policy for tool execution. (see [below for nested schema](#nestedatt--items--tools--agent_toolset_20260401--configs--web_search--permission_policy))
- `user_location` (Attributes) Approximate user location for search result localization. (see [below for nested schema](#nestedatt--items--tools--agent_toolset_20260401--configs--web_search--user_location))
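
One possible audit over these attributes is finding agents that enable web search without listing any `allowed_domains`. This is a sketch that assumes a configured provider and treats a null list the same as an empty one; the output name is hypothetical.

```terraform
data "anthropic_beta_agents" "all" {}

# Hypothetical output: enabled web_search configs that have no allowed_domains.
output "web_search_without_allowlist" {
  value = flatten([
    for agent in data.anthropic_beta_agents.all.items : [
      for tool in try(agent.tools[*], []) : [
        for cfg in try(tool.agent_toolset_20260401.configs[*], []) : {
          agent_id        = agent.id
          blocked_domains = cfg.web_search.blocked_domains
        }
        # length(null) errors, so try() maps that case to 0.
        if try(cfg.web_search.enabled, false) == true && try(length(cfg.web_search.allowed_domains), 0) == 0
      ]
    ]
  ])
}
```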

<a id="nestedatt--items--tools--agent_toolset_20260401--configs--web_search--permission_policy"></a>
### Nested Schema for `items.tools.agent_toolset_20260401.configs.web_search.permission_policy`

Read-Only:

- `always_allow` (Attributes) (see [below for nested schema](#nestedatt--items--tools--agent_toolset_20260401--configs--web_search--permission_policy--always_allow))
- `always_ask` (Attributes) (see [below for nested schema](#nestedatt--items--tools--agent_toolset_20260401--configs--web_search--permission_policy--always_ask))
- `auto` (Attributes) (see [below for nested schema](#nestedatt--items--tools--agent_toolset_20260401--configs--web_search--permission_policy--auto))

<a id="nestedatt--items--tools--agent_toolset_20260401--configs--web_search--permission_policy--always_allow"></a>
### Nested Schema for `items.tools.agent_toolset_20260401.configs.web_search.permission_policy.always_allow`


<a id="nestedatt--items--tools--agent_toolset_20260401--configs--web_search--permission_policy--always_ask"></a>
### Nested Schema for `items.tools.agent_toolset_20260401.configs.web_search.permission_policy.always_ask`


<a id="nestedatt--items--tools--agent_toolset_20260401--configs--web_search--permission_policy--auto"></a>
### Nested Schema for `items.tools.agent_toolset_20260401.configs.web_search.permission_policy.auto`



<a id="nestedatt--items--tools--agent_toolset_20260401--configs--web_search--user_location"></a>
### Nested Schema for `items.tools.agent_toolset_20260401.configs.web_search.user_location`

Read-Only:

- `city` (String) City name.
- `country` (String) Uppercase two-letter ISO 3166-1 alpha-2 country code.
- `region` (String) Region or state name.
- `timezone` (String) IANA timezone identifier, e.g. `America/Los_Angeles`.
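
The location fields can be used, for instance, to group agents by the country their search results are localized to. A minimal sketch, assuming a configured provider and that any of the fields may be null; `search_locations` and `agents_by_search_country` are hypothetical names.

```terraform
data "anthropic_beta_agents" "all" {}

locals {
  # Hypothetical local: one entry per web_search config that sets user_location.
  search_locations = flatten([
    for agent in data.anthropic_beta_agents.all.items : [
      for tool in try(agent.tools[*], []) : [
        for cfg in try(tool.agent_toolset_20260401.configs[*], []) : {
          agent_id = agent.id
          country  = cfg.web_search.user_location.country
        } if try(cfg.web_search.user_location, null) != null
      ]
    ]
  ])
}

output "agents_by_search_country" {
  # The trailing "..." groups all agent IDs that share a country code.
  # Assumption: country may be null, and null cannot be a map key.
  value = {
    for loc in local.search_locations : loc.country => loc.agent_id...
    if loc.country != null
  }
}
```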



<a id="nestedatt--items--tools--agent_toolset_20260401--configs--write"></a>
### Nested Schema for `items.tools.agent_toolset_20260401.configs.write`

Read-Only:

- `enabled` (Boolean)
- `permission_policy` (Attributes) Permission policy for tool execution. (see [below for nested schema](#nestedatt--items--tools--agent_toolset_20260401--configs--write--permission_policy))

<a id="nestedatt--items--tools--agent_toolset_20260401--configs--write--permission_policy"></a>
### Nested Schema for `items.tools.agent_toolset_20260401.configs.write.permission_policy`

Read-Only:

- `always_allow` (Attributes) (see [below for nested schema](#nestedatt--items--tools--agent_toolset_20260401--configs--write--permission_policy--always_allow))
- `always_ask` (Attributes) (see [below for nested schema](#nestedatt--items--tools--agent_toolset_20260401--configs--write--permission_policy--always_ask))
- `auto` (Attributes) (see [below for nested schema](#nestedatt--items--tools--agent_toolset_20260401--configs--write--permission_policy--auto))
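
These variants could back a simple policy check. The sketch below warns when an agent enables `write` with `always_allow`, assuming a configured provider, Terraform 1.5 or later (for `check` blocks), and that unselected policy variants are null. The local and check names are hypothetical.

```terraform
data "anthropic_beta_agents" "all" {}

locals {
  # Hypothetical local: agents whose write config is enabled with always_allow.
  always_allow_writers = distinct(flatten([
    for agent in data.anthropic_beta_agents.all.items : [
      for tool in try(agent.tools[*], []) : [
        for cfg in try(tool.agent_toolset_20260401.configs[*], []) : agent.id
        # Assumption: always_allow is non-null only when it is the selected policy.
        if try(cfg.write.enabled, false) == true && try(cfg.write.permission_policy.always_allow, null) != null
      ]
    ]
  ]))
}

# A failed check assertion is reported as a warning and does not block the run.
check "write_is_not_always_allowed" {
  assert {
    condition     = length(local.always_allow_writers) == 0
    error_message = "write uses always_allow on: ${join(", ", local.always_allow_writers)}"
  }
}
```

The check inspects only explicit `write` entries in `configs`; it does not look at `default_config`.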

<a id="nestedatt--items--tools--agent_toolset_20260401--configs--write--permission_policy--always_allow"></a>
### Nested Schema for `items.tools.agent_toolset_20260401.configs.write.permission_policy.always_allow`


<a id="nestedatt--items--tools--agent_toolset_20260401--configs--write--permission_policy--always_ask"></a>
### Nested Schema for `items.tools.agent_toolset_20260401.configs.write.permission_policy.always_ask`


<a id="nestedatt--items--tools--agent_toolset_20260401--configs--write--permission_policy--auto"></a>
### Nested Schema for `items.tools.agent_toolset_20260401.configs.write.permission_policy.auto`





<a id="nestedatt--items--tools--agent_toolset_20260401--default_config"></a>
### Nested Schema for `items.tools.agent_toolset_20260401.default_config`

Read-Only:

- `enabled` (Boolean)
- `permission_policy` (Attributes) Permission policy for tool execution. (see [below for nested schema](#nestedatt--items--tools--agent_toolset_20260401--default_config--permission_policy))

<a id="nestedatt--items--tools--agent_toolset_20260401--default_config--permission_policy"></a>
### Nested Schema for `items.tools.agent_toolset_20260401.default_config.permission_policy`

Read-Only:

- `always_allow` (Attributes) (see [below for nested schema](#nestedatt--items--tools--agent_toolset_20260401--default_config--permission_policy--always_allow))
- `always_ask` (Attributes) (see [below for nested schema](#nestedatt--items--tools--agent_toolset_20260401--default_config--permission_policy--always_ask))
- `auto` (Attributes) (see [below for nested schema](#nestedatt--items--tools--agent_toolset_20260401--default_config--permission_policy--auto))
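
To summarize toolset defaults across agents, the selected policy can be reduced to its name. A sketch under the assumptions that the provider is configured and that at most one policy variant is non-null; the output name is hypothetical.

```terraform
data "anthropic_beta_agents" "all" {}

# Hypothetical output: the default_config of each agent toolset, flattened.
output "agent_toolset_defaults" {
  value = flatten([
    for agent in data.anthropic_beta_agents.all.items : [
      for tool in try(agent.tools[*], []) : {
        agent_id = agent.id
        enabled  = tool.agent_toolset_20260401.default_config.enabled
        # Assumption: at most one variant is set; one() fails if several are.
        policy = tool.agent_toolset_20260401.default_config.permission_policy == null ? null : one([
          for name, variant in tool.agent_toolset_20260401.default_config.permission_policy : name
          if variant != null
        ])
      } if try(tool.agent_toolset_20260401.default_config, null) != null
    ]
  ])
}
```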

<a id="nestedatt--items--tools--agent_toolset_20260401--default_config--permission_policy--always_allow"></a>
### Nested Schema for `items.tools.agent_toolset_20260401.default_config.permission_policy.always_allow`


<a id="nestedatt--items--tools--agent_toolset_20260401--default_config--permission_policy--always_ask"></a>
### Nested Schema for `items.tools.agent_toolset_20260401.default_config.permission_policy.always_ask`


<a id="nestedatt--items--tools--agent_toolset_20260401--default_config--permission_policy--auto"></a>
### Nested Schema for `items.tools.agent_toolset_20260401.default_config.permission_policy.auto`





<a id="nestedatt--items--tools--custom"></a>
### Nested Schema for `items.tools.custom`

Read-Only:

- `description` (String)
- `input_schema` (String) JSON Schema for custom tool input parameters.
- `name` (String)
- `permission_policy` (Attributes) Permission policy for this tool. May be absent if none was set, in which case `always_allow` applies. (see [below for nested schema](#nestedatt--items--tools--custom--permission_policy))
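
Because `input_schema` is a string and `permission_policy` can be absent, both usually need a small transformation before use. A minimal sketch, assuming a configured provider, that `input_schema` holds a JSON-encoded schema with its parameters under `properties`, and that at most one policy variant is non-null. The output name is hypothetical.

```terraform
data "anthropic_beta_agents" "all" {}

# Hypothetical output: each custom tool with its parameter names and effective policy.
output "custom_tools" {
  value = flatten([
    for agent in data.anthropic_beta_agents.all.items : [
      for tool in try(agent.tools[*], []) : {
        agent_id = agent.id
        name     = tool.custom.name
        # Assumption: parameters live under the JSON Schema "properties" keyword.
        parameters = try(keys(jsondecode(tool.custom.input_schema).properties), [])
        # An absent policy means always_allow; otherwise use the non-null variant's name.
        policy = tool.custom.permission_policy == null ? "always_allow" : one([
          for name, variant in tool.custom.permission_policy : name if variant != null
        ])
      } if tool.custom != null
    ]
  ])
}
```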

<a id="nestedatt--items--tools--custom--permission_policy"></a>
### Nested Schema for `items.tools.custom.permission_policy`

Read-Only:

- `always_allow` (Attributes) (see [below for nested schema](#nestedatt--items--tools--custom--permission_policy--always_allow))
- `always_ask` (Attributes) (see [below for nested schema](#nestedatt--items--tools--custom--permission_policy--always_ask))
- `auto` (Attributes) (see [below for nested schema](#nestedatt--items--tools--custom--permission_policy--auto))

<a id="nestedatt--items--tools--custom--permission_policy--always_allow"></a>
### Nested Schema for `items.tools.custom.permission_policy.always_allow`


<a id="nestedatt--items--tools--custom--permission_policy--always_ask"></a>
### Nested Schema for `items.tools.custom.permission_policy.always_ask`


<a id="nestedatt--items--tools--custom--permission_policy--auto"></a>
### Nested Schema for `items.tools.custom.permission_policy.auto`




<a id="nestedatt--items--tools--mcp_toolset"></a>
### Nested Schema for `items.tools.mcp_toolset`

Read-Only:

- `configs` (Attributes List) (see [below for nested schema](#nestedatt--items--tools--mcp_toolset--configs))
- `default_config` (Attributes) Resolved default configuration for all tools from an MCP server. (see [below for nested schema](#nestedatt--items--tools--mcp_toolset--default_config))
- `mcp_server_name` (String)

<a id="nestedatt--items--tools--mcp_toolset--configs"></a>
### Nested Schema for `items.tools.mcp_toolset.configs`

Read-Only:

- `enabled` (Boolean)
- `name` (String)
- `permission_policy` (Attributes) Permission policy for tool execution. (see [below for nested schema](#nestedatt--items--tools--mcp_toolset--configs--permission_policy))
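
Comparing each entry with the toolset's `default_config` shows which MCP tools are switched on or off individually. This sketch assumes a configured provider and that `mcp_toolset` is null on entries of other tool types; the output name is hypothetical.

```terraform
data "anthropic_beta_agents" "all" {}

# Hypothetical output: MCP tools whose enabled flag differs from the server default.
output "mcp_tools_differing_from_default" {
  value = flatten([
    for agent in data.anthropic_beta_agents.all.items : [
      for tool in try(agent.tools[*], []) : [
        # Assumption: non-MCP entries have a null mcp_toolset, so try() skips them.
        for cfg in try(tool.mcp_toolset.configs[*], []) : {
          agent_id = agent.id
          server   = tool.mcp_toolset.mcp_server_name
          tool     = cfg.name
          enabled  = cfg.enabled
        } if cfg.enabled != try(tool.mcp_toolset.default_config.enabled, null)
      ]
    ]
  ])
}
```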

<a id="nestedatt--items--tools--mcp_toolset--configs--permission_policy"></a>
### Nested Schema for `items.tools.mcp_toolset.configs.permission_policy`

Read-Only:

- `always_allow` (Attributes) (see [below for nested schema](#nestedatt--items--tools--mcp_toolset--configs--permission_policy--always_allow))
- `always_ask` (Attributes) (see [below for nested schema](#nestedatt--items--tools--mcp_toolset--configs--permission_policy--always_ask))
- `auto` (Attributes) (see [below for nested schema](#nestedatt--items--tools--mcp_toolset--configs--permission_policy--auto))

<a id="nestedatt--items--tools--mcp_toolset--configs--permission_policy--always_allow"></a>
### Nested Schema for `items.tools.mcp_toolset.configs.permission_policy.always_allow`


<a id="nestedatt--items--tools--mcp_toolset--configs--permission_policy--always_ask"></a>
### Nested Schema for `items.tools.mcp_toolset.configs.permission_policy.always_ask`


<a id="nestedatt--items--tools--mcp_toolset--configs--permission_policy--auto"></a>
### Nested Schema for `items.tools.mcp_toolset.configs.permission_policy.auto`




<a id="nestedatt--items--tools--mcp_toolset--default_config"></a>
### Nested Schema for `items.tools.mcp_toolset.default_config`

Read-Only:

- `enabled` (Boolean)
- `permission_policy` (Attributes) Permission policy for tool execution. (see [below for nested schema](#nestedatt--items--tools--mcp_toolset--default_config--permission_policy))

<a id="nestedatt--items--tools--mcp_toolset--default_config--permission_policy"></a>
### Nested Schema for `items.tools.mcp_toolset.default_config.permission_policy`

Read-Only:

- `always_allow` (Attributes) (see [below for nested schema](#nestedatt--items--tools--mcp_toolset--default_config--permission_policy--always_allow))
- `always_ask` (Attributes) (see [below for nested schema](#nestedatt--items--tools--mcp_toolset--default_config--permission_policy--always_ask))
- `auto` (Attributes) (see [below for nested schema](#nestedatt--items--tools--mcp_toolset--default_config--permission_policy--auto))

<a id="nestedatt--items--tools--mcp_toolset--default_config--permission_policy--always_allow"></a>
### Nested Schema for `items.tools.mcp_toolset.default_config.permission_policy.always_allow`


<a id="nestedatt--items--tools--mcp_toolset--default_config--permission_policy--always_ask"></a>
### Nested Schema for `items.tools.mcp_toolset.default_config.permission_policy.always_ask`


<a id="nestedatt--items--tools--mcp_toolset--default_config--permission_policy--auto"></a>
### Nested Schema for `items.tools.mcp_toolset.default_config.permission_policy.auto`
