---
# generated by https://github.com/hashicorp/terraform-plugin-docs
page_title: "anthropic_beta_bedrock_agent Data Source - Anthropic"
subcategory: ""
description: |-
  A Managed Agents agent on Amazon Bedrock.
---

# anthropic_beta_bedrock_agent (Data Source)

A Managed Agents `agent` on Amazon Bedrock.
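
## Example Usage

A minimal sketch of reading the most recent version of an agent, assuming the Anthropic provider is already configured. The `example` label, the output names, and the `agent_id` value are placeholders.

```terraform
# Assumption: the Anthropic provider is configured elsewhere in this module.
data "anthropic_beta_bedrock_agent" "example" {
  agent_id = "your-agent-id" # placeholder
}

# Human-readable name of the agent.
output "agent_name" {
  value = data.anthropic_beta_bedrock_agent.example.name
}

# Model the agent uses.
output "agent_model" {
  value = data.anthropic_beta_bedrock_agent.example.model.id
}
```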



<!-- schema generated by tfplugindocs -->
## Schema

### Required

- `agent_id` (String) Unique identifier of the agent to retrieve.

### Optional

- `betas` (List of String) Values to send in the `anthropic-beta` header, in addition to `managed-agents-2026-04-01` (always sent) and the provider's `betas`.
- `version` (Number) Agent version. Omit for the most recent version. Must be at least 1 if specified.
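
The optional arguments can be combined to pin a version and send extra beta values. This is a sketch: the `extra_betas` variable, the `pinned` label, the `agent_id` value, and the version number are hypothetical.

```terraform
# Hypothetical variable; managed-agents-2026-04-01 is always sent, so it need not be listed.
variable "extra_betas" {
  type    = list(string)
  default = []
}

data "anthropic_beta_bedrock_agent" "pinned" {
  agent_id = "your-agent-id" # placeholder
  version  = 1               # must be at least 1; omit for the most recent version
  betas    = var.extra_betas
}
```

Pinning `version` keeps the result stable when a newer version of the agent is written.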

### Read-Only

- `archived_at` (String) When the agent was archived. Null if not archived.
- `created_at` (String) When version 1 was created. The same on every version.
- `created_by` (Attributes) The caller that created the agent. The same on every version. Null when no creator was recorded. (see [below for nested schema](#nestedatt--created_by))
- `description` (String) Description of what the agent does. Null until set.
- `execution_identity` (Attributes) The IAM role that a session of this agent can take when its create-session request names no role (see the description of `execution_identity` on create session). Its object form is `{"type": "aws_role", "role_arn": "<role ARN>"}`; this data source exposes the ARN as `aws_role.role_arn`. This field does not restrict the roles of the agent's sessions: a create-session request can name another role. It is not the execution role of the session's sandbox. Null only for an agent that was stored with no role, which no request can create. (see [below for nested schema](#nestedatt--execution_identity))
- `id` (String) Unique identifier of the retrieved agent.
- `mcp_servers` (Attributes List) MCP servers the agent connects to. (see [below for nested schema](#nestedatt--mcp_servers))
- `metadata` (Map of String) Arbitrary key-value metadata.
- `model` (Attributes) Model the agent uses. (see [below for nested schema](#nestedatt--model))
- `multiagent` (Attributes) Multiagent orchestration configuration. Null when the agent is single-threaded. (see [below for nested schema](#nestedatt--multiagent))
- `name` (String) Human-readable name of the agent.
- `resource_arn` (String) ARN of the agent itself, not of an IAM role. It never changes. Null for an agent that was created without one.
- `skills` (Attributes List) Folders of skills available to the agent. (see [below for nested schema](#nestedatt--skills))
- `system` (String) System prompt. Null until set.
- `tools` (Attributes List) Tool configurations available to the agent, with every default filled in. (see [below for nested schema](#nestedatt--tools))
- `updated_at` (String) When this version was written.
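
Several read-only attributes can be null, so a configuration may need to check or guard them. One possible approach, assuming Terraform 1.2 or later for `postcondition`, rejects an archived agent and reads the default role without failing on null. The labels and the `agent_id` value are placeholders.

```terraform
data "anthropic_beta_bedrock_agent" "active" {
  agent_id = "your-agent-id" # placeholder

  # Assumption: Terraform 1.2 or later, which supports postconditions.
  lifecycle {
    postcondition {
      condition     = self.archived_at == null
      error_message = "The agent is archived."
    }
  }
}

# try() falls back to null when execution_identity or aws_role is null.
output "default_session_role_arn" {
  value = try(data.anthropic_beta_bedrock_agent.active.execution_identity.aws_role.role_arn, null)
}
```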

<a id="nestedatt--created_by"></a>
### Nested Schema for `created_by`

Read-Only:

- `iam_user_actor` (Attributes) (see [below for nested schema](#nestedatt--created_by--iam_user_actor))
- `person_actor` (Attributes) (see [below for nested schema](#nestedatt--created_by--person_actor))
- `role_actor` (Attributes) (see [below for nested schema](#nestedatt--created_by--role_actor))
- `root_user_actor` (Attributes) (see [below for nested schema](#nestedatt--created_by--root_user_actor))
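
A sketch of identifying the creator, assuming that at most one actor attribute is non-null and the others are null. The local and output names and the `agent_id` value are hypothetical.

```terraform
data "anthropic_beta_bedrock_agent" "audited" {
  agent_id = "your-agent-id" # placeholder
}

locals {
  creator = data.anthropic_beta_bedrock_agent.audited.created_by
}

# Assumption: at most one actor attribute is non-null.
output "creator_kind" {
  value = local.creator == null ? null : one([
    for kind, actor in local.creator : kind if actor != null
  ])
}

# person_actor has no ARN, so this is null for that case or when no creator was recorded.
output "creator_arn" {
  value = try(
    local.creator.iam_user_actor.arn,
    local.creator.role_actor.arn,
    local.creator.root_user_actor.arn,
    null,
  )
}
```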

<a id="nestedatt--created_by--iam_user_actor"></a>
### Nested Schema for `created_by.iam_user_actor`

Read-Only:

- `arn` (String) The IAM user's ARN at the time of the request. Renaming the user changes its ARN and not its ID.
- `iam_user_id` (String) The IAM user's unique ID.


<a id="nestedatt--created_by--person_actor"></a>
### Nested Schema for `created_by.person_actor`

Read-Only:

- `issuer` (String) The person's identity provider.
- `subject` (String) The person's subject at that identity provider.


<a id="nestedatt--created_by--role_actor"></a>
### Nested Schema for `created_by.role_actor`

Read-Only:

- `arn` (String) The IAM role's ARN.
- `role_id` (String) The IAM role's unique ID.


<a id="nestedatt--created_by--root_user_actor"></a>
### Nested Schema for `created_by.root_user_actor`

Read-Only:

- `arn` (String) The root user's ARN.



<a id="nestedatt--execution_identity"></a>
### Nested Schema for `execution_identity`

Read-Only:

- `aws_role` (Attributes) (see [below for nested schema](#nestedatt--execution_identity--aws_role))

<a id="nestedatt--execution_identity--aws_role"></a>
### Nested Schema for `execution_identity.aws_role`

Read-Only:

- `role_arn` (String) The IAM role's ARN.



<a id="nestedatt--mcp_servers"></a>
### Nested Schema for `mcp_servers`

Read-Only:

- `aws_agentcore_gateway` (Attributes) (see [below for nested schema](#nestedatt--mcp_servers--aws_agentcore_gateway))

<a id="nestedatt--mcp_servers--aws_agentcore_gateway"></a>
### Nested Schema for `mcp_servers.aws_agentcore_gateway`

Read-Only:

- `gateway_arn` (String) ARN of the gateway.
- `name` (String) Unique name of this server, referenced by `mcp_toolset` configurations.
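
Because each server name is unique, the list can be turned into a map keyed by name. A minimal sketch, assuming `mcp_servers` is a list (possibly empty) rather than null; the labels and the `agent_id` value are placeholders.

```terraform
data "anthropic_beta_bedrock_agent" "with_mcp" {
  agent_id = "your-agent-id" # placeholder
}

# Maps each server name to its gateway ARN.
# Assumption: mcp_servers is never null.
output "gateway_arns" {
  value = {
    for server in data.anthropic_beta_bedrock_agent.with_mcp.mcp_servers :
    server.aws_agentcore_gateway.name => server.aws_agentcore_gateway.gateway_arn
    if server.aws_agentcore_gateway != null
  }
}
```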



<a id="nestedatt--model"></a>
### Nested Schema for `model`

Read-Only:

- `effort` (Attributes) How hard Claude works on each inference call. One of `low`, `medium`, `high`, `xhigh`, `max`. Always present; resolved to the per-model default at save time when not supplied. (see [below for nested schema](#nestedatt--model--effort))
- `id` (String) The model that powers the agent. See [models](https://docs.anthropic.com/en/docs/models-overview) for additional details and options.
- `inference_geo` (String) Geographic region for model inference. When unset, requests fall back to the workspace's `default_inference_geo`.
- `speed` (String) Inference speed mode. `fast` provides significantly faster output token generation at premium pricing. Defaults to `standard`. Not all models support `fast`; invalid combinations are rejected at create time. Available values: `standard`, `fast`.

<a id="nestedatt--model--effort"></a>
### Nested Schema for `model.effort`

Read-Only:

- `high` (Attributes) (see [below for nested schema](#nestedatt--model--effort--high))
- `low` (Attributes) (see [below for nested schema](#nestedatt--model--effort--low))
- `max` (Attributes) (see [below for nested schema](#nestedatt--model--effort--max))
- `medium` (Attributes) (see [below for nested schema](#nestedatt--model--effort--medium))
- `xhigh` (Attributes) (see [below for nested schema](#nestedatt--model--effort--xhigh))
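
The effort level appears as nested attributes rather than as a string. A sketch of recovering the level name, assuming the selected level is the only non-null attribute; the labels and the `agent_id` value are placeholders.

```terraform
data "anthropic_beta_bedrock_agent" "tuned" {
  agent_id = "your-agent-id" # placeholder
}

# Assumption: exactly one of low, medium, high, xhigh, max is non-null.
# one() raises an error if more than one level matches.
output "effort_level" {
  value = one([
    for level, value in data.anthropic_beta_bedrock_agent.tuned.model.effort :
    level if value != null
  ])
}
```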

<a id="nestedatt--model--effort--high"></a>
### Nested Schema for `model.effort.high`


<a id="nestedatt--model--effort--low"></a>
### Nested Schema for `model.effort.low`


<a id="nestedatt--model--effort--max"></a>
### Nested Schema for `model.effort.max`


<a id="nestedatt--model--effort--medium"></a>
### Nested Schema for `model.effort.medium`


<a id="nestedatt--model--effort--xhigh"></a>
### Nested Schema for `model.effort.xhigh`




<a id="nestedatt--multiagent"></a>
### Nested Schema for `multiagent`

Read-Only:

- `coordinator` (Attributes) (see [below for nested schema](#nestedatt--multiagent--coordinator))

<a id="nestedatt--multiagent--coordinator"></a>
### Nested Schema for `multiagent.coordinator`

Read-Only:

- `agents` (Attributes List) Agents the coordinator may spawn as session threads, each resolved to a specific version. (see [below for nested schema](#nestedatt--multiagent--coordinator--agents))

<a id="nestedatt--multiagent--coordinator--agents"></a>
### Nested Schema for `multiagent.coordinator.agents`

Read-Only:

- `agent` (Attributes) (see [below for nested schema](#nestedatt--multiagent--coordinator--agents--agent))

<a id="nestedatt--multiagent--coordinator--agents--agent"></a>
### Nested Schema for `multiagent.coordinator.agents.agent`

Read-Only:

- `id` (String)
- `version` (Number)
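
Each entry is resolved to a specific version, so the agents a coordinator may spawn can be looked up in turn. A sketch, assuming each entry's `id` is accepted as `agent_id`; the labels, the `roster` local, and the coordinator's ID are hypothetical.

```terraform
data "anthropic_beta_bedrock_agent" "coordinator" {
  agent_id = "your-coordinator-agent-id" # placeholder
}

locals {
  # Empty when the agent is single-threaded (multiagent is null).
  roster = try(data.anthropic_beta_bedrock_agent.coordinator.multiagent.coordinator.agents, [])
}

# Assumption: each entry's id is a valid agent_id for this data source.
data "anthropic_beta_bedrock_agent" "member" {
  for_each = {
    for entry in local.roster :
    "${entry.agent.id}:${entry.agent.version}" => entry.agent
    if entry.agent != null
  }

  agent_id = each.value.id
  version  = each.value.version
}

output "member_names" {
  value = { for key, agent in data.anthropic_beta_bedrock_agent.member : key => agent.name }
}
```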





<a id="nestedatt--skills"></a>
### Nested Schema for `skills`

Read-Only:

- `s3_mount` (Attributes) (see [below for nested schema](#nestedatt--skills--s3_mount))
- `sandbox_path` (Attributes) (see [below for nested schema](#nestedatt--skills--sandbox_path))

<a id="nestedatt--skills--s3_mount"></a>
### Nested Schema for `skills.s3_mount`

Read-Only:

- `mount_path` (String) Where the folder is mounted in the sandbox.
- `region` (String) AWS Region of the bucket.
- `s3_uri` (String) The S3 folder, with exactly one trailing `/`. `{session_id}` is returned as written.


<a id="nestedatt--skills--sandbox_path"></a>
### Nested Schema for `skills.sandbox_path`

Read-Only:

- `path` (String) Absolute path of the folder.
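
Both skill variants carry a folder path. A sketch that lists one path per skill folder, assuming `skills` is not null and each entry sets exactly one of `s3_mount` and `sandbox_path`; the labels and the `agent_id` value are placeholders.

```terraform
data "anthropic_beta_bedrock_agent" "skilled" {
  agent_id = "your-agent-id" # placeholder
}

# Assumption: each entry sets exactly one of s3_mount and sandbox_path.
output "skill_paths" {
  value = [
    for skill in data.anthropic_beta_bedrock_agent.skilled.skills :
    skill.s3_mount != null ? skill.s3_mount.mount_path : skill.sandbox_path.path
  ]
}
```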



<a id="nestedatt--tools"></a>
### Nested Schema for `tools`

Read-Only:

- `agent_toolset_20260401` (Attributes) (see [below for nested schema](#nestedatt--tools--agent_toolset_20260401))
- `custom` (Attributes) (see [below for nested schema](#nestedatt--tools--custom))
- `mcp_toolset` (Attributes) (see [below for nested schema](#nestedatt--tools--mcp_toolset))
- `memory_toolset_20261030` (Attributes) (see [below for nested schema](#nestedatt--tools--memory_toolset_20261030))
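
A sketch of inspecting the tool list, assuming each entry sets exactly one of these attributes and that `custom.input_schema` holds the schema as a JSON-encoded string. The labels and the `agent_id` value are placeholders.

```terraform
data "anthropic_beta_bedrock_agent" "tooled" {
  agent_id = "your-agent-id" # placeholder
}

locals {
  tools = data.anthropic_beta_bedrock_agent.tooled.tools
}

# Assumption: each entry has exactly one non-null attribute, which names its kind.
output "tool_kinds" {
  value = [for tool in local.tools : one([for kind, config in tool : kind if config != null])]
}

# Assumption: input_schema is a JSON-encoded string.
output "custom_tool_schemas" {
  value = [for tool in local.tools : jsondecode(tool.custom.input_schema) if tool.custom != null]
}
```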

<a id="nestedatt--tools--agent_toolset_20260401"></a>
### Nested Schema for `tools.agent_toolset_20260401`

Read-Only:

- `configs` (Attributes List) (see [below for nested schema](#nestedatt--tools--agent_toolset_20260401--configs))
- `default_config` (Attributes) Resolved default configuration for agent tools. (see [below for nested schema](#nestedatt--tools--agent_toolset_20260401--default_config))

<a id="nestedatt--tools--agent_toolset_20260401--configs"></a>
### Nested Schema for `tools.agent_toolset_20260401.configs`

Read-Only:

- `bash` (Attributes) (see [below for nested schema](#nestedatt--tools--agent_toolset_20260401--configs--bash))
- `edit` (Attributes) (see [below for nested schema](#nestedatt--tools--agent_toolset_20260401--configs--edit))
- `glob` (Attributes) (see [below for nested schema](#nestedatt--tools--agent_toolset_20260401--configs--glob))
- `grep` (Attributes) (see [below for nested schema](#nestedatt--tools--agent_toolset_20260401--configs--grep))
- `read` (Attributes) (see [below for nested schema](#nestedatt--tools--agent_toolset_20260401--configs--read))
- `web_fetch` (Attributes) (see [below for nested schema](#nestedatt--tools--agent_toolset_20260401--configs--web_fetch))
- `web_search` (Attributes) (see [below for nested schema](#nestedatt--tools--agent_toolset_20260401--configs--web_search))
- `write` (Attributes) (see [below for nested schema](#nestedatt--tools--agent_toolset_20260401--configs--write))

<a id="nestedatt--tools--agent_toolset_20260401--configs--bash"></a>
### Nested Schema for `tools.agent_toolset_20260401.configs.bash`

Read-Only:

- `enabled` (Boolean)
- `permission_policy` (Attributes) Permission policy for tool execution. (see [below for nested schema](#nestedatt--tools--agent_toolset_20260401--configs--bash--permission_policy))

<a id="nestedatt--tools--agent_toolset_20260401--configs--bash--permission_policy"></a>
### Nested Schema for `tools.agent_toolset_20260401.configs.bash.permission_policy`

Read-Only:

- `always_allow` (Attributes) (see [below for nested schema](#nestedatt--tools--agent_toolset_20260401--configs--bash--permission_policy--always_allow))
- `always_ask` (Attributes) (see [below for nested schema](#nestedatt--tools--agent_toolset_20260401--configs--bash--permission_policy--always_ask))
- `auto` (Attributes) (see [below for nested schema](#nestedatt--tools--agent_toolset_20260401--configs--bash--permission_policy--auto))
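
One way to use these attributes is to flag an enabled `bash` tool whose policy is `always_allow`. This sketch assumes Terraform 1.5 or later for `check` blocks and that unselected policies are null; the labels and the `agent_id` value are hypothetical.

```terraform
data "anthropic_beta_bedrock_agent" "reviewed" {
  agent_id = "your-agent-id" # placeholder
}

locals {
  # Collects every bash entry from the agent toolset's configs list.
  bash_configs = flatten([
    for tool in data.anthropic_beta_bedrock_agent.reviewed.tools : [
      for config in tool.agent_toolset_20260401.configs : config.bash if config.bash != null
    ] if tool.agent_toolset_20260401 != null
  ])
}

# Assumptions: Terraform 1.5 or later; unselected policies are null.
# A failed check produces a warning and does not block the run.
check "bash_not_always_allowed" {
  assert {
    condition = alltrue([
      for bash in local.bash_configs :
      bash.permission_policy.always_allow == null if bash.enabled == true
    ])
    error_message = "The bash tool is enabled with the always_allow policy."
  }
}
```

The sketch reads only `configs` and does not consult `default_config`.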

<a id="nestedatt--tools--agent_toolset_20260401--configs--bash--permission_policy--always_allow"></a>
### Nested Schema for `tools.agent_toolset_20260401.configs.bash.permission_policy.always_allow`


<a id="nestedatt--tools--agent_toolset_20260401--configs--bash--permission_policy--always_ask"></a>
### Nested Schema for `tools.agent_toolset_20260401.configs.bash.permission_policy.always_ask`


<a id="nestedatt--tools--agent_toolset_20260401--configs--bash--permission_policy--auto"></a>
### Nested Schema for `tools.agent_toolset_20260401.configs.bash.permission_policy.auto`




<a id="nestedatt--tools--agent_toolset_20260401--configs--edit"></a>
### Nested Schema for `tools.agent_toolset_20260401.configs.edit`

Read-Only:

- `enabled` (Boolean)
- `permission_policy` (Attributes) Permission policy for tool execution. (see [below for nested schema](#nestedatt--tools--agent_toolset_20260401--configs--edit--permission_policy))

<a id="nestedatt--tools--agent_toolset_20260401--configs--edit--permission_policy"></a>
### Nested Schema for `tools.agent_toolset_20260401.configs.edit.permission_policy`

Read-Only:

- `always_allow` (Attributes) (see [below for nested schema](#nestedatt--tools--agent_toolset_20260401--configs--edit--permission_policy--always_allow))
- `always_ask` (Attributes) (see [below for nested schema](#nestedatt--tools--agent_toolset_20260401--configs--edit--permission_policy--always_ask))
- `auto` (Attributes) (see [below for nested schema](#nestedatt--tools--agent_toolset_20260401--configs--edit--permission_policy--auto))

<a id="nestedatt--tools--agent_toolset_20260401--configs--edit--permission_policy--always_allow"></a>
### Nested Schema for `tools.agent_toolset_20260401.configs.edit.permission_policy.always_allow`


<a id="nestedatt--tools--agent_toolset_20260401--configs--edit--permission_policy--always_ask"></a>
### Nested Schema for `tools.agent_toolset_20260401.configs.edit.permission_policy.always_ask`


<a id="nestedatt--tools--agent_toolset_20260401--configs--edit--permission_policy--auto"></a>
### Nested Schema for `tools.agent_toolset_20260401.configs.edit.permission_policy.auto`




<a id="nestedatt--tools--agent_toolset_20260401--configs--glob"></a>
### Nested Schema for `tools.agent_toolset_20260401.configs.glob`

Read-Only:

- `enabled` (Boolean)
- `permission_policy` (Attributes) Permission policy for tool execution. (see [below for nested schema](#nestedatt--tools--agent_toolset_20260401--configs--glob--permission_policy))

<a id="nestedatt--tools--agent_toolset_20260401--configs--glob--permission_policy"></a>
### Nested Schema for `tools.agent_toolset_20260401.configs.glob.permission_policy`

Read-Only:

- `always_allow` (Attributes) (see [below for nested schema](#nestedatt--tools--agent_toolset_20260401--configs--glob--permission_policy--always_allow))
- `always_ask` (Attributes) (see [below for nested schema](#nestedatt--tools--agent_toolset_20260401--configs--glob--permission_policy--always_ask))
- `auto` (Attributes) (see [below for nested schema](#nestedatt--tools--agent_toolset_20260401--configs--glob--permission_policy--auto))

<a id="nestedatt--tools--agent_toolset_20260401--configs--glob--permission_policy--always_allow"></a>
### Nested Schema for `tools.agent_toolset_20260401.configs.glob.permission_policy.always_allow`


<a id="nestedatt--tools--agent_toolset_20260401--configs--glob--permission_policy--always_ask"></a>
### Nested Schema for `tools.agent_toolset_20260401.configs.glob.permission_policy.always_ask`


<a id="nestedatt--tools--agent_toolset_20260401--configs--glob--permission_policy--auto"></a>
### Nested Schema for `tools.agent_toolset_20260401.configs.glob.permission_policy.auto`




<a id="nestedatt--tools--agent_toolset_20260401--configs--grep"></a>
### Nested Schema for `tools.agent_toolset_20260401.configs.grep`

Read-Only:

- `enabled` (Boolean)
- `permission_policy` (Attributes) Permission policy for tool execution. (see [below for nested schema](#nestedatt--tools--agent_toolset_20260401--configs--grep--permission_policy))

<a id="nestedatt--tools--agent_toolset_20260401--configs--grep--permission_policy"></a>
### Nested Schema for `tools.agent_toolset_20260401.configs.grep.permission_policy`

Read-Only:

- `always_allow` (Attributes) (see [below for nested schema](#nestedatt--tools--agent_toolset_20260401--configs--grep--permission_policy--always_allow))
- `always_ask` (Attributes) (see [below for nested schema](#nestedatt--tools--agent_toolset_20260401--configs--grep--permission_policy--always_ask))
- `auto` (Attributes) (see [below for nested schema](#nestedatt--tools--agent_toolset_20260401--configs--grep--permission_policy--auto))

<a id="nestedatt--tools--agent_toolset_20260401--configs--grep--permission_policy--always_allow"></a>
### Nested Schema for `tools.agent_toolset_20260401.configs.grep.permission_policy.always_allow`


<a id="nestedatt--tools--agent_toolset_20260401--configs--grep--permission_policy--always_ask"></a>
### Nested Schema for `tools.agent_toolset_20260401.configs.grep.permission_policy.always_ask`


<a id="nestedatt--tools--agent_toolset_20260401--configs--grep--permission_policy--auto"></a>
### Nested Schema for `tools.agent_toolset_20260401.configs.grep.permission_policy.auto`




<a id="nestedatt--tools--agent_toolset_20260401--configs--read"></a>
### Nested Schema for `tools.agent_toolset_20260401.configs.read`

Read-Only:

- `enabled` (Boolean)
- `permission_policy` (Attributes) Permission policy for tool execution. (see [below for nested schema](#nestedatt--tools--agent_toolset_20260401--configs--read--permission_policy))

<a id="nestedatt--tools--agent_toolset_20260401--configs--read--permission_policy"></a>
### Nested Schema for `tools.agent_toolset_20260401.configs.read.permission_policy`

Read-Only:

- `always_allow` (Attributes) (see [below for nested schema](#nestedatt--tools--agent_toolset_20260401--configs--read--permission_policy--always_allow))
- `always_ask` (Attributes) (see [below for nested schema](#nestedatt--tools--agent_toolset_20260401--configs--read--permission_policy--always_ask))
- `auto` (Attributes) (see [below for nested schema](#nestedatt--tools--agent_toolset_20260401--configs--read--permission_policy--auto))

<a id="nestedatt--tools--agent_toolset_20260401--configs--read--permission_policy--always_allow"></a>
### Nested Schema for `tools.agent_toolset_20260401.configs.read.permission_policy.always_allow`


<a id="nestedatt--tools--agent_toolset_20260401--configs--read--permission_policy--always_ask"></a>
### Nested Schema for `tools.agent_toolset_20260401.configs.read.permission_policy.always_ask`


<a id="nestedatt--tools--agent_toolset_20260401--configs--read--permission_policy--auto"></a>
### Nested Schema for `tools.agent_toolset_20260401.configs.read.permission_policy.auto`




<a id="nestedatt--tools--agent_toolset_20260401--configs--web_fetch"></a>
### Nested Schema for `tools.agent_toolset_20260401.configs.web_fetch`

Read-Only:

- `allowed_domains` (List of String)
- `blocked_domains` (List of String)
- `enabled` (Boolean)
- `max_content_tokens` (Number)
- `permission_policy` (Attributes) Permission policy for tool execution. (see [below for nested schema](#nestedatt--tools--agent_toolset_20260401--configs--web_fetch--permission_policy))
- `url_sources` (Attributes) Which sources contribute URLs the tool may fetch, always in the object form. Null when not set, which allows every source. (see [below for nested schema](#nestedatt--tools--agent_toolset_20260401--configs--web_fetch--url_sources))

<a id="nestedatt--tools--agent_toolset_20260401--configs--web_fetch--permission_policy"></a>
### Nested Schema for `tools.agent_toolset_20260401.configs.web_fetch.permission_policy`

Read-Only:

- `always_allow` (Attributes) (see [below for nested schema](#nestedatt--tools--agent_toolset_20260401--configs--web_fetch--permission_policy--always_allow))
- `always_ask` (Attributes) (see [below for nested schema](#nestedatt--tools--agent_toolset_20260401--configs--web_fetch--permission_policy--always_ask))
- `auto` (Attributes) (see [below for nested schema](#nestedatt--tools--agent_toolset_20260401--configs--web_fetch--permission_policy--auto))

<a id="nestedatt--tools--agent_toolset_20260401--configs--web_fetch--permission_policy--always_allow"></a>
### Nested Schema for `tools.agent_toolset_20260401.configs.web_fetch.permission_policy.always_allow`


<a id="nestedatt--tools--agent_toolset_20260401--configs--web_fetch--permission_policy--always_ask"></a>
### Nested Schema for `tools.agent_toolset_20260401.configs.web_fetch.permission_policy.always_ask`


<a id="nestedatt--tools--agent_toolset_20260401--configs--web_fetch--permission_policy--auto"></a>
### Nested Schema for `tools.agent_toolset_20260401.configs.web_fetch.permission_policy.auto`



<a id="nestedatt--tools--agent_toolset_20260401--configs--web_fetch--url_sources"></a>
### Nested Schema for `tools.agent_toolset_20260401.configs.web_fetch.url_sources`

Read-Only:

- `client_tool_results` (Attributes) Which custom tools' results contribute URLs that may be fetched. Null when not set, which allows every custom tool's results. (see [below for nested schema](#nestedatt--tools--agent_toolset_20260401--configs--web_fetch--url_sources--client_tool_results))
- `server_tool_results` (Attributes) Which of the `web_search` and `web_fetch` tools' results contribute URLs that may be fetched. Null when not set, which allows both. (see [below for nested schema](#nestedatt--tools--agent_toolset_20260401--configs--web_fetch--url_sources--server_tool_results))
- `user_input` (Attributes) Whether URLs in the text of user messages may be fetched. Null when not set, which allows them. (see [below for nested schema](#nestedatt--tools--agent_toolset_20260401--configs--web_fetch--url_sources--user_input))
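
Null is permissive at each level here, so a check has to look for an explicit `none`. A sketch for `user_input`, assuming unselected variants are null; the labels and the `agent_id` value are placeholders.

```terraform
data "anthropic_beta_bedrock_agent" "fetcher" {
  agent_id = "your-agent-id" # placeholder
}

locals {
  # Collects every web_fetch entry from the agent toolset's configs list.
  web_fetch_configs = flatten([
    for tool in data.anthropic_beta_bedrock_agent.fetcher.tools : [
      for config in tool.agent_toolset_20260401.configs : config.web_fetch if config.web_fetch != null
    ] if tool.agent_toolset_20260401 != null
  ])
}

# True unless user_input selects none; a null url_sources or user_input counts as allowed.
# Assumption: none is null when it is not the selected variant.
output "user_message_urls_allowed" {
  value = [
    for fetch in local.web_fetch_configs :
    try(fetch.url_sources.user_input.none, null) == null
  ]
}
```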

<a id="nestedatt--tools--agent_toolset_20260401--configs--web_fetch--url_sources--client_tool_results"></a>
### Nested Schema for `tools.agent_toolset_20260401.configs.web_fetch.url_sources.client_tool_results`

Read-Only:

- `all` (Attributes) (see [below for nested schema](#nestedatt--tools--agent_toolset_20260401--configs--web_fetch--url_sources--client_tool_results--all))
- `except` (Attributes) (see [below for nested schema](#nestedatt--tools--agent_toolset_20260401--configs--web_fetch--url_sources--client_tool_results--except))
- `none` (Attributes) (see [below for nested schema](#nestedatt--tools--agent_toolset_20260401--configs--web_fetch--url_sources--client_tool_results--none))
- `only` (Attributes) (see [below for nested schema](#nestedatt--tools--agent_toolset_20260401--configs--web_fetch--url_sources--client_tool_results--only))

<a id="nestedatt--tools--agent_toolset_20260401--configs--web_fetch--url_sources--client_tool_results--all"></a>
### Nested Schema for `tools.agent_toolset_20260401.configs.web_fetch.url_sources.client_tool_results.all`


<a id="nestedatt--tools--agent_toolset_20260401--configs--web_fetch--url_sources--client_tool_results--except"></a>
### Nested Schema for `tools.agent_toolset_20260401.configs.web_fetch.url_sources.client_tool_results.except`

Read-Only:

- `tools` (Attributes List) The tools whose results do not contribute. Between 1 and 128 entries, each with a unique name. An empty list is rejected; use `all` to allow every tool's results. (see [below for nested schema](#nestedatt--tools--agent_toolset_20260401--configs--web_fetch--url_sources--client_tool_results--except--tools))

<a id="nestedatt--tools--agent_toolset_20260401--configs--web_fetch--url_sources--client_tool_results--except--tools"></a>
### Nested Schema for `tools.agent_toolset_20260401.configs.web_fetch.url_sources.client_tool_results.except.tools`

Read-Only:

- `name` (String) Name of the tool. Matched exactly, including case.



<a id="nestedatt--tools--agent_toolset_20260401--configs--web_fetch--url_sources--client_tool_results--none"></a>
### Nested Schema for `tools.agent_toolset_20260401.configs.web_fetch.url_sources.client_tool_results.none`


<a id="nestedatt--tools--agent_toolset_20260401--configs--web_fetch--url_sources--client_tool_results--only"></a>
### Nested Schema for `tools.agent_toolset_20260401.configs.web_fetch.url_sources.client_tool_results.only`

Read-Only:

- `tools` (Attributes List) The tools whose results contribute. Between 1 and 128 entries, each with a unique name. An empty list is rejected; use `none` to allow no tool's results. (see [below for nested schema](#nestedatt--tools--agent_toolset_20260401--configs--web_fetch--url_sources--client_tool_results--only--tools))

<a id="nestedatt--tools--agent_toolset_20260401--configs--web_fetch--url_sources--client_tool_results--only--tools"></a>
### Nested Schema for `tools.agent_toolset_20260401.configs.web_fetch.url_sources.client_tool_results.only.tools`

Read-Only:

- `name` (String) Name of the tool. Matched exactly, including case.




<a id="nestedatt--tools--agent_toolset_20260401--configs--web_fetch--url_sources--server_tool_results"></a>
### Nested Schema for `tools.agent_toolset_20260401.configs.web_fetch.url_sources.server_tool_results`

Read-Only:

- `all` (Attributes) (see [below for nested schema](#nestedatt--tools--agent_toolset_20260401--configs--web_fetch--url_sources--server_tool_results--all))
- `except` (Attributes) (see [below for nested schema](#nestedatt--tools--agent_toolset_20260401--configs--web_fetch--url_sources--server_tool_results--except))
- `none` (Attributes) (see [below for nested schema](#nestedatt--tools--agent_toolset_20260401--configs--web_fetch--url_sources--server_tool_results--none))
- `only` (Attributes) (see [below for nested schema](#nestedatt--tools--agent_toolset_20260401--configs--web_fetch--url_sources--server_tool_results--only))

<a id="nestedatt--tools--agent_toolset_20260401--configs--web_fetch--url_sources--server_tool_results--all"></a>
### Nested Schema for `tools.agent_toolset_20260401.configs.web_fetch.url_sources.server_tool_results.all`


<a id="nestedatt--tools--agent_toolset_20260401--configs--web_fetch--url_sources--server_tool_results--except"></a>
### Nested Schema for `tools.agent_toolset_20260401.configs.web_fetch.url_sources.server_tool_results.except`

Read-Only:

- `tools` (Attributes List) The tools whose results do not contribute. Between 1 and 128 entries, each with a unique name. An empty list is rejected; use `all` to allow every tool's results. (see [below for nested schema](#nestedatt--tools--agent_toolset_20260401--configs--web_fetch--url_sources--server_tool_results--except--tools))

<a id="nestedatt--tools--agent_toolset_20260401--configs--web_fetch--url_sources--server_tool_results--except--tools"></a>
### Nested Schema for `tools.agent_toolset_20260401.configs.web_fetch.url_sources.server_tool_results.except.tools`

Read-Only:

- `name` (String) Name of the tool. Matched exactly, including case.



<a id="nestedatt--tools--agent_toolset_20260401--configs--web_fetch--url_sources--server_tool_results--none"></a>
### Nested Schema for `tools.agent_toolset_20260401.configs.web_fetch.url_sources.server_tool_results.none`


<a id="nestedatt--tools--agent_toolset_20260401--configs--web_fetch--url_sources--server_tool_results--only"></a>
### Nested Schema for `tools.agent_toolset_20260401.configs.web_fetch.url_sources.server_tool_results.only`

Read-Only:

- `tools` (Attributes List) The tools whose results contribute. Between 1 and 128 entries, each with a unique name. An empty list is rejected; use `none` to allow no tool's results. (see [below for nested schema](#nestedatt--tools--agent_toolset_20260401--configs--web_fetch--url_sources--server_tool_results--only--tools))

<a id="nestedatt--tools--agent_toolset_20260401--configs--web_fetch--url_sources--server_tool_results--only--tools"></a>
### Nested Schema for `tools.agent_toolset_20260401.configs.web_fetch.url_sources.server_tool_results.only.tools`

Read-Only:

- `name` (String) Name of the tool. Matched exactly, including case.




<a id="nestedatt--tools--agent_toolset_20260401--configs--web_fetch--url_sources--user_input"></a>
### Nested Schema for `tools.agent_toolset_20260401.configs.web_fetch.url_sources.user_input`

Read-Only:

- `all` (Attributes) (see [below for nested schema](#nestedatt--tools--agent_toolset_20260401--configs--web_fetch--url_sources--user_input--all))
- `none` (Attributes) (see [below for nested schema](#nestedatt--tools--agent_toolset_20260401--configs--web_fetch--url_sources--user_input--none))

<a id="nestedatt--tools--agent_toolset_20260401--configs--web_fetch--url_sources--user_input--all"></a>
### Nested Schema for `tools.agent_toolset_20260401.configs.web_fetch.url_sources.user_input.all`


<a id="nestedatt--tools--agent_toolset_20260401--configs--web_fetch--url_sources--user_input--none"></a>
### Nested Schema for `tools.agent_toolset_20260401.configs.web_fetch.url_sources.user_input.none`





<a id="nestedatt--tools--agent_toolset_20260401--configs--web_search"></a>
### Nested Schema for `tools.agent_toolset_20260401.configs.web_search`

Read-Only:

- `allowed_domains` (List of String)
- `blocked_domains` (List of String)
- `enabled` (Boolean)
- `permission_policy` (Attributes) Permission policy for tool execution. (see [below for nested schema](#nestedatt--tools--agent_toolset_20260401--configs--web_search--permission_policy))
- `user_location` (Attributes) Approximate user location for search result localization. (see [below for nested schema](#nestedatt--tools--agent_toolset_20260401--configs--web_search--user_location))

<a id="nestedatt--tools--agent_toolset_20260401--configs--web_search--permission_policy"></a>
### Nested Schema for `tools.agent_toolset_20260401.configs.web_search.permission_policy`

Read-Only:

- `always_allow` (Attributes) (see [below for nested schema](#nestedatt--tools--agent_toolset_20260401--configs--web_search--permission_policy--always_allow))
- `always_ask` (Attributes) (see [below for nested schema](#nestedatt--tools--agent_toolset_20260401--configs--web_search--permission_policy--always_ask))
- `auto` (Attributes) (see [below for nested schema](#nestedatt--tools--agent_toolset_20260401--configs--web_search--permission_policy--auto))

<a id="nestedatt--tools--agent_toolset_20260401--configs--web_search--permission_policy--always_allow"></a>
### Nested Schema for `tools.agent_toolset_20260401.configs.web_search.permission_policy.always_allow`


<a id="nestedatt--tools--agent_toolset_20260401--configs--web_search--permission_policy--always_ask"></a>
### Nested Schema for `tools.agent_toolset_20260401.configs.web_search.permission_policy.always_ask`


<a id="nestedatt--tools--agent_toolset_20260401--configs--web_search--permission_policy--auto"></a>
### Nested Schema for `tools.agent_toolset_20260401.configs.web_search.permission_policy.auto`



<a id="nestedatt--tools--agent_toolset_20260401--configs--web_search--user_location"></a>
### Nested Schema for `tools.agent_toolset_20260401.configs.web_search.user_location`

Read-Only:

- `city` (String) City name.
- `country` (String) Two-letter ISO 3166-1 country code, uppercase.
- `region` (String) Region or state name.
- `timezone` (String) IANA timezone identifier, e.g. "America/Los_Angeles".



<a id="nestedatt--tools--agent_toolset_20260401--configs--write"></a>
### Nested Schema for `tools.agent_toolset_20260401.configs.write`

Read-Only:

- `enabled` (Boolean)
- `permission_policy` (Attributes) Permission policy for tool execution. (see [below for nested schema](#nestedatt--tools--agent_toolset_20260401--configs--write--permission_policy))

<a id="nestedatt--tools--agent_toolset_20260401--configs--write--permission_policy"></a>
### Nested Schema for `tools.agent_toolset_20260401.configs.write.permission_policy`

Read-Only:

- `always_allow` (Attributes) (see [below for nested schema](#nestedatt--tools--agent_toolset_20260401--configs--write--permission_policy--always_allow))
- `always_ask` (Attributes) (see [below for nested schema](#nestedatt--tools--agent_toolset_20260401--configs--write--permission_policy--always_ask))
- `auto` (Attributes) (see [below for nested schema](#nestedatt--tools--agent_toolset_20260401--configs--write--permission_policy--auto))

<a id="nestedatt--tools--agent_toolset_20260401--configs--write--permission_policy--always_allow"></a>
### Nested Schema for `tools.agent_toolset_20260401.configs.write.permission_policy.always_allow`


<a id="nestedatt--tools--agent_toolset_20260401--configs--write--permission_policy--always_ask"></a>
### Nested Schema for `tools.agent_toolset_20260401.configs.write.permission_policy.always_ask`


<a id="nestedatt--tools--agent_toolset_20260401--configs--write--permission_policy--auto"></a>
### Nested Schema for `tools.agent_toolset_20260401.configs.write.permission_policy.auto`





<a id="nestedatt--tools--agent_toolset_20260401--default_config"></a>
### Nested Schema for `tools.agent_toolset_20260401.default_config`

Read-Only:

- `enabled` (Boolean) Whether tools in this toolset are enabled by default.
- `permission_policy` (Attributes) Permission policy for tool execution. (see [below for nested schema](#nestedatt--tools--agent_toolset_20260401--default_config--permission_policy))

<a id="nestedatt--tools--agent_toolset_20260401--default_config--permission_policy"></a>
### Nested Schema for `tools.agent_toolset_20260401.default_config.permission_policy`

Read-Only:

- `always_allow` (Attributes) (see [below for nested schema](#nestedatt--tools--agent_toolset_20260401--default_config--permission_policy--always_allow))
- `always_ask` (Attributes) (see [below for nested schema](#nestedatt--tools--agent_toolset_20260401--default_config--permission_policy--always_ask))
- `auto` (Attributes) (see [below for nested schema](#nestedatt--tools--agent_toolset_20260401--default_config--permission_policy--auto))
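
The three policy attributes have no fields of their own, so a plain string is often easier to work with. A minimal sketch that derives one, assuming `tools` is a non-null list with unused variants set to null and that at most one policy attribute is non-null. The label, output name, and agent ID are hypothetical.

```terraform
data "anthropic_beta_bedrock_agent" "default_policy_example" {
  agent_id = "<agent-id>" # Hypothetical placeholder.
}

output "agent_toolset_default_policy" {
  value = [
    for tool in data.anthropic_beta_bedrock_agent.default_policy_example.tools :
    # Assumption: at most one policy attribute is non-null; keep its name.
    one([
      for name, policy in tool.agent_toolset_20260401.default_config.permission_policy :
      name if policy != null
    ])
    if tool.agent_toolset_20260401 != null
  ]
}
```

`one()` returns null for an empty list and raises an error for more than one element, so a broken assumption surfaces instead of being hidden.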

<a id="nestedatt--tools--agent_toolset_20260401--default_config--permission_policy--always_allow"></a>
### Nested Schema for `tools.agent_toolset_20260401.default_config.permission_policy.always_allow`


<a id="nestedatt--tools--agent_toolset_20260401--default_config--permission_policy--always_ask"></a>
### Nested Schema for `tools.agent_toolset_20260401.default_config.permission_policy.always_ask`


<a id="nestedatt--tools--agent_toolset_20260401--default_config--permission_policy--auto"></a>
### Nested Schema for `tools.agent_toolset_20260401.default_config.permission_policy.auto`





<a id="nestedatt--tools--custom"></a>
### Nested Schema for `tools.custom`

Read-Only:

- `description` (String) Description of the custom tool.
- `input_schema` (String) JSON Schema for the custom tool's input parameters.
- `name` (String) Name of the custom tool.
- `permission_policy` (Attributes) Permission policy for this tool. May be absent if none was set, which is equivalent to `always_allow`. (see [below for nested schema](#nestedatt--tools--custom--permission_policy))
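
A sketch that summarizes each custom tool: it decodes `input_schema` to list the parameter names and treats an absent policy as `always_allow`. It assumes `tools` is a non-null list with unused variants set to null, that `input_schema` holds JSON text, that an absent policy appears as null, and that custom tool names are unique. The label, output name, and agent ID are hypothetical.

```terraform
data "anthropic_beta_bedrock_agent" "custom_tools_example" {
  agent_id = "<agent-id>" # Hypothetical placeholder.
}

output "custom_tools" {
  value = {
    # Assumption: custom tool names are unique, so they can be map keys.
    for tool in data.anthropic_beta_bedrock_agent.custom_tools_example.tools :
    tool.custom.name => {
      # Assumption: input_schema is JSON text. No `properties` gives an empty list.
      parameters = keys(try(jsondecode(tool.custom.input_schema).properties, {}))

      # Assumption: an absent policy is null, which means always_allow.
      policy = tool.custom.permission_policy == null ? "always_allow" : one([
        for name, policy in tool.custom.permission_policy : name if policy != null
      ])
    }
    if tool.custom != null
  }
}
```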

<a id="nestedatt--tools--custom--permission_policy"></a>
### Nested Schema for `tools.custom.permission_policy`

Read-Only:

- `always_allow` (Attributes) (see [below for nested schema](#nestedatt--tools--custom--permission_policy--always_allow))
- `always_ask` (Attributes) (see [below for nested schema](#nestedatt--tools--custom--permission_policy--always_ask))
- `auto` (Attributes) (see [below for nested schema](#nestedatt--tools--custom--permission_policy--auto))

<a id="nestedatt--tools--custom--permission_policy--always_allow"></a>
### Nested Schema for `tools.custom.permission_policy.always_allow`


<a id="nestedatt--tools--custom--permission_policy--always_ask"></a>
### Nested Schema for `tools.custom.permission_policy.always_ask`


<a id="nestedatt--tools--custom--permission_policy--auto"></a>
### Nested Schema for `tools.custom.permission_policy.auto`




<a id="nestedatt--tools--mcp_toolset"></a>
### Nested Schema for `tools.mcp_toolset`

Read-Only:

- `configs` (Attributes List) Configuration for individual tools from the MCP server. (see [below for nested schema](#nestedatt--tools--mcp_toolset--configs))
- `default_config` (Attributes) Resolved default configuration for all tools from the MCP server. (see [below for nested schema](#nestedatt--tools--mcp_toolset--default_config))
- `mcp_server_name` (String) Name of the MCP server that provides the tools.

<a id="nestedatt--tools--mcp_toolset--configs"></a>
### Nested Schema for `tools.mcp_toolset.configs`

Read-Only:

- `enabled` (Boolean) Whether the tool is enabled.
- `name` (String) Name of the MCP tool that this entry configures.
- `permission_policy` (Attributes) Permission policy for tool execution. (see [below for nested schema](#nestedatt--tools--mcp_toolset--configs--permission_policy))
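
These entries can be regrouped by server to see which tools are configured individually. A minimal sketch, assuming `tools` and `configs` are non-null lists, unused variants of a `tools` element are null, each server appears in one toolset, and tool names are unique within a server. The label, output name, and agent ID are hypothetical.

```terraform
data "anthropic_beta_bedrock_agent" "mcp_configs_example" {
  agent_id = "<agent-id>" # Hypothetical placeholder.
}

output "mcp_tool_configs" {
  # Shape: server name => (tool name => enabled).
  value = {
    # Assumption: server names and per-server tool names are unique.
    for tool in data.anthropic_beta_bedrock_agent.mcp_configs_example.tools :
    tool.mcp_toolset.mcp_server_name => {
      for config in tool.mcp_toolset.configs : config.name => config.enabled
    }
    if tool.mcp_toolset != null
  }
}
```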

<a id="nestedatt--tools--mcp_toolset--configs--permission_policy"></a>
### Nested Schema for `tools.mcp_toolset.configs.permission_policy`

Read-Only:

- `always_allow` (Attributes) (see [below for nested schema](#nestedatt--tools--mcp_toolset--configs--permission_policy--always_allow))
- `always_ask` (Attributes) (see [below for nested schema](#nestedatt--tools--mcp_toolset--configs--permission_policy--always_ask))
- `auto` (Attributes) (see [below for nested schema](#nestedatt--tools--mcp_toolset--configs--permission_policy--auto))

<a id="nestedatt--tools--mcp_toolset--configs--permission_policy--always_allow"></a>
### Nested Schema for `tools.mcp_toolset.configs.permission_policy.always_allow`


<a id="nestedatt--tools--mcp_toolset--configs--permission_policy--always_ask"></a>
### Nested Schema for `tools.mcp_toolset.configs.permission_policy.always_ask`


<a id="nestedatt--tools--mcp_toolset--configs--permission_policy--auto"></a>
### Nested Schema for `tools.mcp_toolset.configs.permission_policy.auto`




<a id="nestedatt--tools--mcp_toolset--default_config"></a>
### Nested Schema for `tools.mcp_toolset.default_config`

Read-Only:

- `enabled` (Boolean) Whether tools from the MCP server are enabled by default.
- `permission_policy` (Attributes) Permission policy for tool execution. (see [below for nested schema](#nestedatt--tools--mcp_toolset--default_config--permission_policy))
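
As a rough audit, the defaults can be filtered to list servers whose default policy is `always_allow`. This sketch assumes `tools` is a non-null list with unused variants set to null and that the active policy is the attribute that is not null. The label, output name, and agent ID are hypothetical.

```terraform
data "anthropic_beta_bedrock_agent" "mcp_defaults_example" {
  agent_id = "<agent-id>" # Hypothetical placeholder.
}

output "mcp_servers_defaulting_to_always_allow" {
  value = [
    for tool in data.anthropic_beta_bedrock_agent.mcp_defaults_example.tools :
    tool.mcp_toolset.mcp_server_name
    # Assumption: always_allow is non-null only when it is the active policy.
    # try() also skips elements that are not MCP toolsets.
    if try(tool.mcp_toolset.default_config.permission_policy.always_allow, null) != null
  ]
}
```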

<a id="nestedatt--tools--mcp_toolset--default_config--permission_policy"></a>
### Nested Schema for `tools.mcp_toolset.default_config.permission_policy`

Read-Only:

- `always_allow` (Attributes) (see [below for nested schema](#nestedatt--tools--mcp_toolset--default_config--permission_policy--always_allow))
- `always_ask` (Attributes) (see [below for nested schema](#nestedatt--tools--mcp_toolset--default_config--permission_policy--always_ask))
- `auto` (Attributes) (see [below for nested schema](#nestedatt--tools--mcp_toolset--default_config--permission_policy--auto))

<a id="nestedatt--tools--mcp_toolset--default_config--permission_policy--always_allow"></a>
### Nested Schema for `tools.mcp_toolset.default_config.permission_policy.always_allow`


<a id="nestedatt--tools--mcp_toolset--default_config--permission_policy--always_ask"></a>
### Nested Schema for `tools.mcp_toolset.default_config.permission_policy.always_ask`


<a id="nestedatt--tools--mcp_toolset--default_config--permission_policy--auto"></a>
### Nested Schema for `tools.mcp_toolset.default_config.permission_policy.auto`





<a id="nestedatt--tools--memory_toolset_20261030"></a>
### Nested Schema for `tools.memory_toolset_20261030`

Read-Only:

- `configs` (Attributes List) The per-tool entries sent in the request, in the order they were sent. Empty if the request sent none. (see [below for nested schema](#nestedatt--tools--memory_toolset_20261030--configs))
- `default_config` (Attributes) Resolved default configuration for the tools in this toolset. (see [below for nested schema](#nestedatt--tools--memory_toolset_20261030--default_config))

<a id="nestedatt--tools--memory_toolset_20261030--configs"></a>
### Nested Schema for `tools.memory_toolset_20261030.configs`

Read-Only:

- `enabled` (Boolean) Whether the tool is enabled.
- `name` (String) Memory tool identifier. `memory_list`, `memory_read`, and `memory_search` read memory; `memory_write`, `memory_str_replace`, `memory_append`, and `memory_delete` write to it.
  Available values: "memory_list", "memory_read", "memory_search", "memory_write", "memory_str_replace", "memory_append", "memory_delete".
- `permission_policy` (Attributes) Permission policy for tool execution. (see [below for nested schema](#nestedatt--tools--memory_toolset_20261030--configs--permission_policy))
- `type` (String) The same value as `name`.
  Available values: "memory_list", "memory_read", "memory_search", "memory_write", "memory_str_replace", "memory_append", "memory_delete".
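
The split between reading and writing tools can be used to report which writing tools are explicitly enabled. A minimal sketch, assuming `tools` is a non-null list with unused variants set to null. The label, local, output name, and agent ID are hypothetical.

```terraform
data "anthropic_beta_bedrock_agent" "memory_write_example" {
  agent_id = "<agent-id>" # Hypothetical placeholder.
}

locals {
  # The memory tools that write, as listed for `name`.
  memory_write_tools = ["memory_write", "memory_str_replace", "memory_append", "memory_delete"]
}

output "enabled_memory_write_tools" {
  # Assumption: unused variants of a `tools` element are null.
  value = flatten([
    for tool in data.anthropic_beta_bedrock_agent.memory_write_example.tools : [
      for config in tool.memory_toolset_20261030.configs : config.name
      if contains(local.memory_write_tools, config.name) && config.enabled == true
    ] if tool.memory_toolset_20261030 != null
  ])
}
```

Because `configs` holds only the entries the request sent, tools without an entry do not appear in this output.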

<a id="nestedatt--tools--memory_toolset_20261030--configs--permission_policy"></a>
### Nested Schema for `tools.memory_toolset_20261030.configs.permission_policy`

Read-Only:

- `always_allow` (Attributes) (see [below for nested schema](#nestedatt--tools--memory_toolset_20261030--configs--permission_policy--always_allow))
- `always_ask` (Attributes) (see [below for nested schema](#nestedatt--tools--memory_toolset_20261030--configs--permission_policy--always_ask))
- `auto` (Attributes) (see [below for nested schema](#nestedatt--tools--memory_toolset_20261030--configs--permission_policy--auto))

<a id="nestedatt--tools--memory_toolset_20261030--configs--permission_policy--always_allow"></a>
### Nested Schema for `tools.memory_toolset_20261030.configs.permission_policy.always_allow`


<a id="nestedatt--tools--memory_toolset_20261030--configs--permission_policy--always_ask"></a>
### Nested Schema for `tools.memory_toolset_20261030.configs.permission_policy.always_ask`


<a id="nestedatt--tools--memory_toolset_20261030--configs--permission_policy--auto"></a>
### Nested Schema for `tools.memory_toolset_20261030.configs.permission_policy.auto`




<a id="nestedatt--tools--memory_toolset_20261030--default_config"></a>
### Nested Schema for `tools.memory_toolset_20261030.default_config`

Read-Only:

- `enabled` (Boolean) Whether tools in this toolset are enabled by default.
- `permission_policy` (Attributes) Permission policy for tool execution. (see [below for nested schema](#nestedatt--tools--memory_toolset_20261030--default_config--permission_policy))
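
To estimate the `enabled` value for every memory tool, the per-tool entries can be combined with this default. The sketch below assumes that an entry in `configs` takes precedence over `default_config`, that each tool has at most one entry, and that `tools` is a non-null list with unused variants set to null. The label, local, output name, and agent ID are hypothetical.

```terraform
data "anthropic_beta_bedrock_agent" "memory_defaults_example" {
  agent_id = "<agent-id>" # Hypothetical placeholder.
}

locals {
  # Every available value of `configs.name`.
  memory_tool_names = [
    "memory_list", "memory_read", "memory_search",
    "memory_write", "memory_str_replace", "memory_append", "memory_delete",
  ]
}

output "memory_tools_enabled" {
  value = [
    for tool in data.anthropic_beta_bedrock_agent.memory_defaults_example.tools : {
      # Assumption: a `configs` entry overrides `default_config`.
      for name in local.memory_tool_names : name => lookup(
        { for config in tool.memory_toolset_20261030.configs : config.name => config.enabled },
        name,
        tool.memory_toolset_20261030.default_config.enabled,
      )
    } if tool.memory_toolset_20261030 != null
  ]
}
```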

<a id="nestedatt--tools--memory_toolset_20261030--default_config--permission_policy"></a>
### Nested Schema for `tools.memory_toolset_20261030.default_config.permission_policy`

Read-Only:

- `always_allow` (Attributes) (see [below for nested schema](#nestedatt--tools--memory_toolset_20261030--default_config--permission_policy--always_allow))
- `always_ask` (Attributes) (see [below for nested schema](#nestedatt--tools--memory_toolset_20261030--default_config--permission_policy--always_ask))
- `auto` (Attributes) (see [below for nested schema](#nestedatt--tools--memory_toolset_20261030--default_config--permission_policy--auto))

<a id="nestedatt--tools--memory_toolset_20261030--default_config--permission_policy--always_allow"></a>
### Nested Schema for `tools.memory_toolset_20261030.default_config.permission_policy.always_allow`


<a id="nestedatt--tools--memory_toolset_20261030--default_config--permission_policy--always_ask"></a>
### Nested Schema for `tools.memory_toolset_20261030.default_config.permission_policy.always_ask`


<a id="nestedatt--tools--memory_toolset_20261030--default_config--permission_policy--auto"></a>
### Nested Schema for `tools.memory_toolset_20261030.default_config.permission_policy.auto`
