---
# generated by https://github.com/hashicorp/terraform-plugin-docs
page_title: "anthropic_beta_bedrock_agents Data Source - Anthropic"
subcategory: ""
description: |-
  Lists agents, optionally filtered by creation time and archived status.
---

# anthropic_beta_bedrock_agents (Data Source)

Lists agents, optionally filtered by creation time and archived status.

<!-- schema generated by tfplugindocs -->
## Schema

### Optional

- `betas` (List of String) Values to send in the `anthropic-beta` header, in addition to `managed-agents-2026-04-01` (always sent) and the provider's `betas`.
- `created_at_gte` (String) Return agents created at or after this time (inclusive).
- `created_at_lte` (String) Return agents created at or before this time (inclusive).
- `include_archived` (Boolean) Include archived agents in results. Defaults to `false`.
- `max_items` (Number) Maximum number of items to fetch. If unset or 0, all items are fetched.
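
The optional arguments above can be combined as in this minimal sketch, which lists up to 50 agents created within a time window. It assumes the provider is already configured. The `april` label, the `extra_betas` variable, the output name, and the dates are hypothetical.

```terraform
# Hypothetical variable: extra values for the `anthropic-beta` header.
variable "extra_betas" {
  type    = list(string)
  default = []
}

# The "april" label and the dates are hypothetical.
data "anthropic_beta_bedrock_agents" "april" {
  # Sent in addition to `managed-agents-2026-04-01` and the provider's `betas`.
  betas = var.extra_betas

  # Both bounds are inclusive.
  created_at_gte = "2026-04-01T00:00:00Z"
  created_at_lte = "2026-04-30T23:59:59Z"

  # Archived agents are excluded unless this is true.
  include_archived = true

  # Fetch at most 50 items. Omit this or set it to 0 to fetch all of them.
  max_items = 50
}

# Hypothetical output: the number of items fetched, at most `max_items`.
output "april_agent_count" {
  value = length(data.anthropic_beta_bedrock_agents.april.items)
}
```

Because `max_items` caps the fetch, the count can be lower than the number of agents that match the filters.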

### Read-Only

- `items` (Attributes List) The agents returned by the data source. (see [below for nested schema](#nestedatt--items))

<a id="nestedatt--items"></a>
### Nested Schema for `items`

Read-Only:

- `archived_at` (String) When the agent was archived. Null if not archived.
- `created_at` (String) When version 1 of the agent was created. The value is the same on every version.
- `id` (String) Unique identifier of the agent.
- `model` (Attributes) Model the agent uses. A list returns only the model's `id`. (see [below for nested schema](#nestedatt--items--model))
- `name` (String) Human-readable name of the agent.
- `resource_arn` (String) ARN of the agent itself, not of an IAM role. It never changes. Null for an agent that was created without one.
- `updated_at` (String) When the version shown by this item was written.
- `version` (Number) The version of the agent that this item shows. In a list of agents, this is each agent's current version. In a list of one agent's versions, each item shows a different version. Starts at 1 and increments when an update changes the agent.
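
As a sketch of how these attributes might be consumed, the configuration here uses `for` expressions to filter on the two fields documented as nullable, `archived_at` and `resource_arn`. It assumes the provider is already configured. The `all` label and the output names are hypothetical.

```terraform
# The "all" label is hypothetical.
data "anthropic_beta_bedrock_agents" "all" {
  include_archived = true
}

# Hypothetical output: name and current version of each agent that is not
# archived, keyed by agent ID.
output "active_agents" {
  value = {
    for agent in data.anthropic_beta_bedrock_agents.all.items :
    agent.id => {
      name    = agent.name
      version = agent.version
    }
    if agent.archived_at == null
  }
}

# Hypothetical output: agent ARNs, skipping agents created without one.
output "agent_arns" {
  value = [
    for agent in data.anthropic_beta_bedrock_agents.all.items :
    agent.resource_arn
    if agent.resource_arn != null
  ]
}
```

The map is keyed by `id` because it is the unique identifier. The schema does not say that `name` is unique, and Terraform rejects duplicate keys in an ungrouped `for` expression.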

<a id="nestedatt--items--model"></a>
### Nested Schema for `items.model`

Read-Only:

- `id` (String) Identifier of the model that powers the agent.

See [models](https://docs.anthropic.com/en/docs/models-overview) for additional details and options.
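
One possible use of the nested `model.id` attribute is to see which agents share a model. This minimal sketch groups agent names by model ID, assuming the provider is already configured. The `by_model` label and the output name are hypothetical.

```terraform
# The "by_model" label is hypothetical. With no arguments set, all agents
# that are not archived are fetched.
data "anthropic_beta_bedrock_agents" "by_model" {}

# Hypothetical output: map of model ID to the list of agent names using it.
output "agent_names_by_model" {
  value = {
    for agent in data.anthropic_beta_bedrock_agents.by_model.items :
    # The trailing "..." collects values that share a key into a list.
    agent.model.id => agent.name...
  }
}
```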
