---
# generated by https://github.com/hashicorp/terraform-plugin-docs
page_title: "anthropic_beta_bedrock_memories Data Source - Anthropic"
subcategory: ""
description: |-
  
---

# anthropic_beta_bedrock_memories (Data Source)





<!-- schema generated by tfplugindocs -->
## Schema

### Required

- `memory_store_id` (String) The ID of the memory store to list memories from (`memstore_...`).
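
A minimal sketch that sets only the required argument. It assumes the provider is already configured. The variable name and the `all` label are hypothetical.

```terraform
# Hypothetical input variable holding the store ID (memstore_...).
variable "memory_store_id" {
  type = string
}

# Only the required argument is set, so the defaults apply:
# the whole store, every depth, and view = "basic".
data "anthropic_beta_bedrock_memories" "all" {
  memory_store_id = var.memory_store_id
}
```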

### Optional

- `betas` (List of String) Values to send in the `anthropic-beta` header, in addition to `managed-agents-2026-04-01` (always sent) and the provider's `betas`.
- `depth` (Number) How far below `path_prefix` to list. Defaults to `0`, which lists every memory below the prefix. Pass `1` to list only the direct children. Deeper memories are then grouped into `memory_prefix` items.
- `max_items` (Number) Maximum number of items to fetch. If unset or 0, all items are fetched.
- `path_prefix` (String) Return only memories whose path starts with this prefix, such as `/notes/`. The prefix must end with `/` and matches whole segments, so `/notes/` matches `/notes/todo.md` but not `/notes-archive/todo.md`. Omit it to list the whole store. This value appears in request URLs, so do not include secrets or personally identifiable information.
- `view` (String) Whether each memory in the response includes `content`. Defaults to `basic`, which sets `content` to `null`. With `full`, a page holds at most 20 items. Available values: "basic", "full".
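
The optional arguments can be combined to narrow a listing. The sketch below assumes a configured provider; the variable name, the `notes` label, and the limit of 50 are illustrative choices.

```terraform
# Hypothetical input variable holding the store ID (memstore_...).
variable "memory_store_id" {
  type = string
}

data "anthropic_beta_bedrock_memories" "notes" {
  memory_store_id = var.memory_store_id

  # Must end with "/". Matches /notes/todo.md but not /notes-archive/todo.md.
  path_prefix = "/notes/"

  # Direct children only; deeper memories are grouped into memory_prefix items.
  depth = 1

  # Include each memory's content instead of null.
  view = "full"

  # Illustrative cap; unset or 0 fetches all items.
  max_items = 50
}
```

Terraform records data source results in state, so `view = "full"` is best reserved for configurations that actually read `content`.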

### Read-Only

- `items` (Attributes List) The items returned by the data source (see [below for nested schema](#nestedatt--items))
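
Because `items` can mix memories and prefixes when `depth` is `1`, it can help to group them by `type`. This sketch assumes that `memory_prefix` items also populate `path`; the variable, data source label, and output name are hypothetical.

```terraform
# Hypothetical input variable holding the store ID (memstore_...).
variable "memory_store_id" {
  type = string
}

data "anthropic_beta_bedrock_memories" "top_level" {
  memory_store_id = var.memory_store_id
  depth           = 1
}

# Maps each type ("memory", "memory_prefix") to a list of paths.
# The trailing "..." enables grouping mode in the for expression.
# Assumption: memory_prefix items have a non-null path.
output "paths_by_type" {
  value = {
    for item in data.anthropic_beta_bedrock_memories.top_level.items :
    item.type => item.path...
  }
}
```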

<a id="nestedatt--items"></a>
### Nested Schema for `items`

Read-Only:

- `content` (String) The memory's UTF-8 text content, or `null` when the response uses `view=basic`.

The maximum size is 100 kB (102,400 bytes).
- `content_sha256` (String) Lowercase hex SHA-256 digest of the UTF-8 `content` bytes (64 characters). The server applies no normalization, so clients can compute the same hash locally for staleness checks and as the value for a `content_sha256` precondition on update. Always populated, regardless of `view`.
- `content_size_bytes` (Number) The size of the memory's `content` in UTF-8 bytes. It is set regardless of `view`.
- `created_at` (String) When this memory was created, in RFC 3339 format.
- `id` (String) The unique ID of the memory (`mem_...`). It stays the same when the memory's path changes. To retrieve, update, or delete the memory, pass this ID.
- `memory_store_id` (String) ID of the memory store this memory belongs to (a `memstore_...` value).
- `memory_version_id` (String) The ID of the memory version that holds the memory's current content (`memver_...`). Memory versions don't have a flag that marks the latest one, so compare their IDs with this field to find it. See the [memory guide](https://platform.claude.com/docs/en/managed-agents/memory#audit-memory-changes) to learn more about memory versions.
- `path` (String) Hierarchical path of the memory within the store, e.g. `/projects/foo/notes.md`. Always starts with `/`. Paths are case-sensitive and unique within a store. Maximum 1,024 bytes.
- `type` (String) The kind of item. A `memory_prefix` item groups deeper memories when `depth` is `1`. Available values: "memory", "memory_prefix".
- `updated_at` (String) When the memory was last changed, in RFC 3339 format. To find out who made the change, look at `created_by` on the memory version that `memory_version_id` references.
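
One way to use `content_sha256` for a staleness check is to compare it with the hash of a local copy. This is a sketch, assuming a hypothetical local file `notes/todo.md` that mirrors the memory at `/notes/todo.md`; the variable, data source label, locals, and output name are also hypothetical.

```terraform
# Hypothetical input variable holding the store ID (memstore_...).
variable "memory_store_id" {
  type = string
}

# The default view ("basic") is enough: content_sha256 is always populated.
data "anthropic_beta_bedrock_memories" "notes" {
  memory_store_id = var.memory_store_id
  path_prefix     = "/notes/"
}

locals {
  # Paths are unique within a store, so they are safe to use as map keys.
  remote_hashes = {
    for item in data.anthropic_beta_bedrock_memories.notes.items :
    item.path => item.content_sha256 if item.type == "memory"
  }

  # Assumption: this UTF-8 file exists next to the module.
  local_hash = filesha256("${path.module}/notes/todo.md")
}

# True when the remote memory is missing or differs from the local file.
output "todo_is_stale" {
  value = lookup(local.remote_hashes, "/notes/todo.md", "") != local.local_hash
}
```

The sketch uses `filesha256` because it hashes the file's raw bytes. Since the server applies no normalization, even a trailing newline or a different line ending produces a different hash.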
