---
# generated by https://github.com/hashicorp/terraform-plugin-docs
page_title: "anthropic_beta_bedrock_memory Data Source - Anthropic"
subcategory: ""
description: |-
  A text document at a path inside a memory store.
  content is null when the response uses view=basic. content_size_bytes and content_sha256 are always set, so you can detect changes without fetching the content. To retrieve, update, or delete a memory, pass its ID, which stays the same when its path changes.
  See the memory guide https://platform.claude.com/docs/en/managed-agents/memory#view-and-edit-memories to learn more about working with memories.
---

# anthropic_beta_bedrock_memory (Data Source)

A text document at a path inside a memory store.

`content` is `null` when the response uses `view=basic`. `content_size_bytes` and `content_sha256` are always set, so you can detect changes without fetching the content. To retrieve, update, or delete a memory, pass its ID, which stays the same when its path changes.

See the [memory guide](https://platform.claude.com/docs/en/managed-agents/memory#view-and-edit-memories) to learn more about working with memories.
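
A minimal sketch of change detection without fetching the text, assuming the provider is already configured. The variable names, the `metadata` label, and the output name are hypothetical.

```terraform
# Hypothetical inputs: supply your own memstore_... and mem_... IDs.
variable "memory_store_id" {
  type = string
}

variable "memory_id" {
  type = string
}

# view = "basic" leaves content null but still returns the size and digest.
data "anthropic_beta_bedrock_memory" "metadata" {
  memory_store_id = var.memory_store_id
  memory_id       = var.memory_id
  view            = "basic"
}

# Hypothetical output: the digest changes whenever the text changes.
output "memory_fingerprint" {
  value = {
    path       = data.anthropic_beta_bedrock_memory.metadata.path
    size_bytes = data.anthropic_beta_bedrock_memory.metadata.content_size_bytes
    sha256     = data.anthropic_beta_bedrock_memory.metadata.content_sha256
  }
}
```

Because the lookup uses `memory_id`, it should keep resolving to the same memory after the memory's path changes.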



<!-- schema generated by tfplugindocs -->
## Schema

### Required

- `memory_store_id` (String) The ID of the memory store that holds the memory (`memstore_...`).

### Optional

- `betas` (List of String) Values to send in the `anthropic-beta` header, in addition to `managed-agents-2026-04-01` (always sent) and the provider's `betas`.
- `find_one_by` (Attributes) (see [below for nested schema](#nestedatt--find_one_by))
- `memory_id` (String) The ID of the memory to retrieve (`mem_...`).
- `view` (String) Whether a `memory` or `memory_version` in the response includes its `content`. Defaults to `full` on retrieve operations and to `basic` on list, create, and update operations.

  With `full`, list operations return at most 20 items per page.

  Available values: "basic", "full".
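
The optional arguments can be combined as in this sketch, which reads a memory's full text and passes extra beta header values. It assumes the provider is already configured. The variable names, the `document` label, and the output name are hypothetical.

```terraform
# Hypothetical inputs: supply your own IDs and any extra beta values.
variable "memory_store_id" {
  type = string
}

variable "memory_id" {
  type = string
}

variable "extra_betas" {
  type    = list(string)
  default = []
}

data "anthropic_beta_bedrock_memory" "document" {
  memory_store_id = var.memory_store_id
  memory_id       = var.memory_id

  # "full" is the default on retrieve; it is set here to make the intent explicit.
  view = "full"

  # Sent in addition to managed-agents-2026-04-01 and the provider's betas.
  betas = var.extra_betas
}

# Hypothetical output, marked sensitive so plan and apply output redact the text.
output "memory_text" {
  value     = data.anthropic_beta_bedrock_memory.document.content
  sensitive = true
}
```

Marking the output `sensitive` only redacts it in CLI output. Terraform still stores the text in state.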

### Read-Only

- `content` (String) The memory's UTF-8 text content, or `null` when the response uses `view=basic`.

The maximum size is 100 kB (102,400 bytes).
- `content_sha256` (String) Lowercase hex SHA-256 digest of the UTF-8 `content` bytes (64 characters). The server applies no normalization, so clients can compute the same hash locally for staleness checks and as the value for a `content_sha256` precondition on update. Always populated, regardless of `view`.
- `content_size_bytes` (Number) The size of the memory's `content` in UTF-8 bytes. It is set regardless of `view`.
- `created_at` (String) When this memory was created, in RFC 3339 format.
- `id` (String) The ID of the retrieved memory (`mem_...`).
- `memory_version_id` (String) The ID of the memory version that holds the memory's current content (`memver_...`).

  Memory versions don't have a flag that marks the latest one. To identify the current version, compare each version's ID with this field.

  See the [memory guide](https://platform.claude.com/docs/en/managed-agents/memory#audit-memory-changes) to learn more about memory versions.
- `path` (String) Hierarchical path of the memory within the store, e.g. `/projects/foo/notes.md`. Always starts with `/`. Paths are case-sensitive and unique within a store. Maximum 1,024 bytes.
- `updated_at` (String) When the memory was last changed, in RFC 3339 format.

  To find out who made the change, look at `created_by` on the memory version that `memory_version_id` references.
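
A sketch of two staleness checks built on the read-only attributes: one compares a local file's digest with `content_sha256`, and the other compares a known version ID with `memory_version_id`. It assumes the provider is already configured and that a local copy exists at `notes.md`. That file name, the variable names, the `remote` label, and the output names are hypothetical.

```terraform
# Hypothetical inputs: memstore_..., mem_..., and memver_... IDs.
variable "memory_store_id" {
  type = string
}

variable "memory_id" {
  type = string
}

variable "known_version_id" {
  type = string
}

# The digest and version ID don't require the content, so "basic" is enough.
data "anthropic_beta_bedrock_memory" "remote" {
  memory_store_id = var.memory_store_id
  memory_id       = var.memory_id
  view            = "basic"
}

locals {
  # Hypothetical local copy; filesha256 returns a lowercase hex digest of the raw bytes.
  local_sha256 = filesha256("${path.module}/notes.md")
}

# True when the local bytes differ from the stored content.
output "local_copy_differs" {
  value = local.local_sha256 != data.anthropic_beta_bedrock_memory.remote.content_sha256
}

# True when the known version still holds the memory's current content.
output "known_version_is_current" {
  value = var.known_version_id == data.anthropic_beta_bedrock_memory.remote.memory_version_id
}
```

Because the server applies no normalization, a difference as small as a trailing newline or CRLF line endings produces a different digest.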

<a id="nestedatt--find_one_by"></a>
### Nested Schema for `find_one_by`

Optional:

- `depth` (Number) How far below `path_prefix` to list. Defaults to `0`, which lists every memory below the prefix.

  Pass `1` to list only the direct children. Deeper memories are then grouped into `memory_prefix` items.
- `path_prefix` (String) Return only memories whose path starts with this prefix, such as `/notes/`. This value appears in request URLs. Do not include secrets or personally identifiable information.

  Omit `path_prefix` to list the whole store. The prefix must end with `/` and matches whole path segments, so `/notes/` matches `/notes/todo.md` but not `/notes-archive/todo.md`.
- `view` (String) Whether each memory in the response includes `content`. Defaults to `basic`, which sets it to `null`.

  With `full`, a page holds at most 20 items.

  Available values: "basic", "full".
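
A minimal sketch of a lookup by path prefix. It assumes that `find_one_by` is used in place of `memory_id` and that the filter matches exactly one item. This page doesn't state what happens with zero or several matches. The variable names, the `by_prefix` label, and the output name are hypothetical, and `endswith` requires Terraform 1.3 or later.

```terraform
# Hypothetical inputs: supply your own memstore_... ID and prefix.
variable "memory_store_id" {
  type = string
}

variable "path_prefix" {
  type    = string
  default = "/notes/"

  # Reject prefixes that lack the required trailing slash before any request is sent.
  validation {
    condition     = endswith(var.path_prefix, "/")
    error_message = "The prefix must end with a slash."
  }
}

# Assumption: the prefix matches exactly one memory.
data "anthropic_beta_bedrock_memory" "by_prefix" {
  memory_store_id = var.memory_store_id

  find_one_by = {
    path_prefix = var.path_prefix
    depth       = 0       # list every memory below the prefix
    view        = "basic" # omit content from the listing
  }
}

# Hypothetical output: the stable mem_... ID of the match.
output "matched_memory_id" {
  value = data.anthropic_beta_bedrock_memory.by_prefix.id
}
```

`find_one_by` is a nested attribute, so it is assigned with `=` rather than written as a block.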
