---
# generated by https://github.com/hashicorp/terraform-plugin-docs
page_title: "anthropic_beta_bedrock_memory_store Data Source - Anthropic"
subcategory: ""
description: |-
  A memory_store on Amazon Bedrock: a named container for agent memories. Attach a store to a session via resources[].
---

# anthropic_beta_bedrock_memory_store (Data Source)

A `memory_store` on Amazon Bedrock: a named container for agent memories. Attach a store to a session via `resources[]`.
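
## Example Usage

A minimal sketch of looking up an existing store by ID and exposing two of its attributes. It assumes the provider is already configured elsewhere in the module. The variable, the `example` label, and the output names are hypothetical.

```terraform
# Hypothetical input: the ID of a store that already exists.
variable "memory_store_id" {
  description = "ID of an existing memory store (memstore_...)."
  type        = string
}

# Read the store. The "example" label is arbitrary.
data "anthropic_beta_bedrock_memory_store" "example" {
  memory_store_id = var.memory_store_id
}

output "memory_store_name" {
  value = data.anthropic_beta_bedrock_memory_store.example.name
}

# Null for a store that was created without an ARN.
output "memory_store_arn" {
  value = data.anthropic_beta_bedrock_memory_store.example.resource_arn
}
```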



<!-- schema generated by tfplugindocs -->
## Schema

### Required

- `memory_store_id` (String) The ID of the memory store to retrieve (`memstore_...`).

### Optional

- `betas` (List of String) Values to send in the `anthropic-beta` header, in addition to `managed-agents-2026-04-01` (always sent) and the provider's `betas`.
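
The sketch below shows one way to pass extra header values for a single lookup, assuming the provider is already configured. The variable names and the `with_betas` label are hypothetical, and no particular beta value is implied.

```terraform
# Hypothetical input: the ID of a store that already exists.
variable "memory_store_id" {
  type = string
}

# Hypothetical input: extra values for the anthropic-beta header.
variable "extra_betas" {
  type    = list(string)
  default = []
}

data "anthropic_beta_bedrock_memory_store" "with_betas" {
  memory_store_id = var.memory_store_id

  # Sent in addition to managed-agents-2026-04-01 and the provider's betas.
  betas = var.extra_betas
}
```

Because `managed-agents-2026-04-01` is always sent, it does not need to appear in this list.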

### Read-Only

- `archived_at` (String) When the memory store was archived. Null if the store has not been archived.
- `backend` (Attributes) Where the store's memories are kept. It never changes. (see [below for nested schema](#nestedatt--backend))
- `created_at` (String) When the memory store was created.
- `created_by` (Attributes) The caller that created the memory store. Null when no creator was recorded. (see [below for nested schema](#nestedatt--created_by))
- `description` (String) Free-text description of what the store contains. Empty string when unset.
- `id` (String) The ID of the memory store (`memstore_...`).
- `metadata` (Map of String) Key-value pairs for your own use.
- `name` (String) Human-readable name for the store.
- `resource_arn` (String) ARN of the memory store itself, not of an IAM role. It never changes. Null for a store that was created without one.
- `updated_at` (String) When the memory store was last changed. Archiving the store also updates this value, but only the first time the store is archived.
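
Several of these attributes signal "unset" with a null or an empty string, so consumers may want to handle those cases explicitly. A minimal sketch, assuming Terraform 1.2 or later (for `postcondition`) and an already configured provider. The variable, the `active` label, the output names, and the `owner` metadata key are hypothetical.

```terraform
# Hypothetical input: the ID of a store that already exists.
variable "memory_store_id" {
  type = string
}

data "anthropic_beta_bedrock_memory_store" "active" {
  memory_store_id = var.memory_store_id

  lifecycle {
    # archived_at is null until the store is archived.
    postcondition {
      condition     = self.archived_at == null
      error_message = "The memory store has been archived."
    }
  }
}

# coalesce skips empty strings, so an unset description falls back to the name.
output "memory_store_label" {
  value = coalesce(
    data.anthropic_beta_bedrock_memory_store.active.description,
    data.anthropic_beta_bedrock_memory_store.active.name,
  )
}

# "owner" is a hypothetical metadata key; try supplies a default if it is absent.
output "memory_store_owner" {
  value = try(data.anthropic_beta_bedrock_memory_store.active.metadata["owner"], "unassigned")
}
```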

<a id="nestedatt--backend"></a>
### Nested Schema for `backend`

Read-Only:

- `managed` (Attributes) (see [below for nested schema](#nestedatt--backend--managed))

<a id="nestedatt--backend--managed"></a>
### Nested Schema for `backend.managed`
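
No attributes are listed for this object, so a configuration can only test whether it is present. A minimal sketch. The variable, label, and output name are hypothetical.

```terraform
# Hypothetical input: the ID of a store that already exists.
variable "memory_store_id" {
  type = string
}

data "anthropic_beta_bedrock_memory_store" "example" {
  memory_store_id = var.memory_store_id
}

# True when the managed object is non-null.
# try also covers the case where backend itself is null.
output "managed_is_present" {
  value = try(data.anthropic_beta_bedrock_memory_store.example.backend.managed, null) != null
}
```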



<a id="nestedatt--created_by"></a>
### Nested Schema for `created_by`

Read-Only:

- `iam_user_actor` (Attributes) (see [below for nested schema](#nestedatt--created_by--iam_user_actor))
- `person_actor` (Attributes) (see [below for nested schema](#nestedatt--created_by--person_actor))
- `role_actor` (Attributes) (see [below for nested schema](#nestedatt--created_by--role_actor))
- `root_user_actor` (Attributes) (see [below for nested schema](#nestedatt--created_by--root_user_actor))
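
The sketch below reports which kind of caller created the store. It assumes that at most one of the four actor objects is non-null (the schema does not state this explicitly) and Terraform 0.15 or later for `one`. The variable, label, local, and output names are hypothetical.

```terraform
# Hypothetical input: the ID of a store that already exists.
variable "memory_store_id" {
  type = string
}

data "anthropic_beta_bedrock_memory_store" "example" {
  memory_store_id = var.memory_store_id
}

locals {
  creator = data.anthropic_beta_bedrock_memory_store.example.created_by

  # Assumption: at most one actor object is set. Collect the names of the
  # non-null attributes; one() fails if more than one is found.
  creator_type = local.creator == null ? null : one([
    for actor_type, actor in local.creator : actor_type if actor != null
  ])
}

# The name of the populated actor attribute, or null when no creator was recorded.
output "creator_type" {
  value = local.creator_type
}
```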

<a id="nestedatt--created_by--iam_user_actor"></a>
### Nested Schema for `created_by.iam_user_actor`

Read-Only:

- `arn` (String) The IAM user's ARN at the time of the request. Renaming the user changes its ARN but not its ID.
- `iam_user_id` (String) The IAM user's unique ID.


<a id="nestedatt--created_by--person_actor"></a>
### Nested Schema for `created_by.person_actor`

Read-Only:

- `issuer` (String) The person's identity provider.
- `subject` (String) The person's subject identifier at that identity provider.


<a id="nestedatt--created_by--role_actor"></a>
### Nested Schema for `created_by.role_actor`

Read-Only:

- `arn` (String) The IAM role's ARN.
- `role_id` (String) The IAM role's unique ID.


<a id="nestedatt--created_by--root_user_actor"></a>
### Nested Schema for `created_by.root_user_actor`

Read-Only:

- `arn` (String) The root user's ARN.
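
Each actor type identifies its caller with different attributes. A minimal sketch that reduces them to one string, assuming at most one actor object is non-null. The variable, label, local, and output names are hypothetical, as is the `issuer|subject` format used for a person.

```terraform
# Hypothetical input: the ID of a store that already exists.
variable "memory_store_id" {
  type = string
}

data "anthropic_beta_bedrock_memory_store" "example" {
  memory_store_id = var.memory_store_id
}

locals {
  creator = data.anthropic_beta_bedrock_memory_store.example.created_by

  # Reading an attribute of a null object is an error, so try moves on to the
  # next candidate. Assumption: at most one actor object is set.
  creator_id = try(
    local.creator.iam_user_actor.iam_user_id,
    local.creator.role_actor.role_id,
    # Hypothetical format: qualify the subject with its issuer.
    "${local.creator.person_actor.issuer}|${local.creator.person_actor.subject}",
    local.creator.root_user_actor.arn,
    null,
  )
}

output "creator_id" {
  value = local.creator_id
}
```

The sketch prefers `iam_user_id` over `arn` for IAM users because renaming a user changes the ARN but not the ID.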
