---
# generated by https://github.com/hashicorp/terraform-plugin-docs
page_title: "anthropic_beta_bedrock_memory_stores Data Source - Anthropic"
subcategory: ""
description: |-
  Lists memory stores, optionally filtered by creation time, creator, and archive status.
---

# anthropic_beta_bedrock_memory_stores (Data Source)

Lists memory stores, optionally filtered by creation time, creator, and archive status.

<!-- schema generated by tfplugindocs -->
## Schema

### Optional

- `betas` (List of String) Values to send in the `anthropic-beta` header, in addition to `managed-agents-2026-04-01` (always sent) and the provider's `betas`.
- `created_at_gte` (String) Return only memory stores created at or after this time (inclusive).
- `created_at_lte` (String) Return only memory stores created at or before this time (inclusive).
- `created_by_me` (Boolean) When true, return only memory stores that the caller created. Defaults to false.
- `include_archived` (Boolean) When true, include archived memory stores in the results. Defaults to false.
- `max_items` (Number) Maximum number of items to fetch. If unset or 0, all items are fetched.
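
The optional arguments above can be combined in a single `data` block. This is a minimal sketch, assuming the Anthropic provider is already configured. The label `recent` and all argument values are hypothetical.

```terraform
# Assumes the Anthropic provider is configured elsewhere in this module.
# The label "recent" and every value below are hypothetical.
data "anthropic_beta_bedrock_memory_stores" "recent" {
  # Only stores the caller created, including archived ones.
  created_by_me    = true
  include_archived = true

  # Fetch at most 50 items. Omit this or set it to 0 to fetch all items.
  max_items = 50
}
```

The sketch leaves `betas` unset, so the `anthropic-beta` header carries only `managed-agents-2026-04-01` and any values from the provider's `betas`.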

### Read-Only

- `items` (Attributes List) The memory stores returned by the data source (see [below for nested schema](#nestedatt--items)).

<a id="nestedatt--items"></a>
### Nested Schema for `items`

Read-Only:

- `archived_at` (String) When the memory store was archived. Null if the store has not been archived.
- `created_at` (String) When the memory store was created.
- `created_by_me` (Boolean) True when the caller that made this list request created the memory store. Otherwise false.
- `id` (String) The unique ID of the memory store (`memstore_...`). Use it to attach the store to a session.
- `name` (String) Human-readable name for the store.
- `resource_arn` (String) ARN of the memory store itself, not of an IAM role. It never changes. Null for a store that was created without one.
- `updated_at` (String) When the memory store was last changed. Archiving the store also updates this value, but only the first time the store is archived.
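
Because `archived_at` and `resource_arn` can be null, it helps to check them when reading `items`. The following is a minimal sketch using `for` expressions, assuming the Anthropic provider is already configured. The label `all`, the local `stores`, and the output names are hypothetical.

```terraform
# Assumes the Anthropic provider is configured elsewhere in this module.
# The label "all", the local, and the output names are hypothetical.
data "anthropic_beta_bedrock_memory_stores" "all" {
  include_archived = true
}

locals {
  stores = data.anthropic_beta_bedrock_memory_stores.all.items
}

# Map of store ID to name, keeping only stores that are not archived.
output "active_store_names_by_id" {
  value = { for s in local.stores : s.id => s.name if s.archived_at == null }
}

# IDs of stores that have been archived.
output "archived_store_ids" {
  value = [for s in local.stores : s.id if s.archived_at != null]
}

# ARNs of all returned stores, skipping stores created without one.
output "store_arns" {
  value = [for s in local.stores : s.resource_arn if s.resource_arn != null]
}
```

The map is keyed by `id` rather than `name` because only `id` is documented as unique, and Terraform rejects duplicate keys in an object `for` expression unless grouping mode is used.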
