---
# generated by https://github.com/hashicorp/terraform-plugin-docs
page_title: "anthropic_beta_claude_tag_bundle Data Source - Anthropic"
subcategory: ""
description: |-
  A Bundle is a named set of connectors, Plugins, repositories, credentials, and domains that Claude can use in a Slack channel or a Slack workspace. You can create and edit a Bundle in claude.ai or through this API, but you can change its connectors or delete it only in claude.ai.
---

# anthropic_beta_claude_tag_bundle (Data Source)

A Bundle is a named set of connectors, Plugins, repositories, credentials, and domains that Claude can use in a Slack channel or a Slack workspace. You can create and edit a Bundle in claude.ai or through this API, but you can change its connectors or delete it only in claude.ai.



<!-- schema generated by tfplugindocs -->
## Schema

### Required

- `bundle_id` (String) The Bundle's identifier, starting with `capp_`.
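
A minimal sketch of looking up a Bundle by its identifier, assuming the Anthropic provider is already configured and Terraform is version 1.3 or later (for `startswith`). The variable, the `example` label, and the output name are hypothetical names chosen for illustration.

```terraform
# Hypothetical input variable that holds the identifier to look up.
variable "bundle_id" {
  type        = string
  description = "Identifier of an existing Bundle."

  # Assumes Terraform 1.3+ for startswith(). Rejects values without the documented prefix.
  validation {
    condition     = startswith(var.bundle_id, "capp_")
    error_message = "The Bundle identifier must start with \"capp_\"."
  }
}

# "example" is an arbitrary local label.
data "anthropic_beta_claude_tag_bundle" "example" {
  bundle_id = var.bundle_id
}

# Hypothetical output that exposes the Bundle's name.
output "bundle_display_name" {
  value = data.anthropic_beta_claude_tag_bundle.example.display_name
}
```

The validation block is optional. It only checks the prefix, so it catches a malformed value early but does not confirm that the Bundle exists.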

### Optional

- `betas` (List of String) Extra values to send in the `anthropic-beta` header. They are sent in addition to `experimental-claude-tag-2026-10-21` (always sent) and any values in the provider's `betas`.
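
A sketch of sending an extra header value for a single lookup, assuming the Anthropic provider is already configured. Both `capp_example` and `example-beta-name` are hypothetical placeholders, not a real identifier or a real beta name.

```terraform
# "with_betas" is an arbitrary local label.
data "anthropic_beta_claude_tag_bundle" "with_betas" {
  bundle_id = "capp_example" # hypothetical placeholder identifier

  # Hypothetical beta name. experimental-claude-tag-2026-10-21 is always
  # sent, so it does not need to be listed here.
  betas = ["example-beta-name"]
}
```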

### Read-Only

- `created_at` (String) Time the Bundle was created.
- `description` (String) What the Bundle is for. Null when the Bundle has no description.
- `display_name` (String) The Bundle's name. Always set.
- `id` (String) The Bundle's identifier, starting with `capp_`.
- `instructions` (String) Instructions for Claude, added to the instructions of every session that can use the Bundle. Null when the Bundle has no instructions.
- `updated_at` (String) Time the Bundle was last changed.
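
Because `description` and `instructions` can be null while `display_name` is always set, configuration that reads them may need a fallback. One possible approach is sketched here, assuming the Anthropic provider is already configured. The identifier `capp_example`, the `details` label, and the output name and keys are hypothetical.

```terraform
# "details" is an arbitrary local label.
data "anthropic_beta_claude_tag_bundle" "details" {
  bundle_id = "capp_example" # hypothetical placeholder identifier
}

# Hypothetical output that summarizes the read-only attributes.
output "bundle_summary" {
  value = {
    id   = data.anthropic_beta_claude_tag_bundle.details.id
    name = data.anthropic_beta_claude_tag_bundle.details.display_name

    # coalesce() returns the first argument that is neither null nor an empty
    # string, so this falls back to the name when there is no description.
    description = coalesce(
      data.anthropic_beta_claude_tag_bundle.details.description,
      data.anthropic_beta_claude_tag_bundle.details.display_name,
    )

    # True only when the Bundle has instructions.
    has_instructions = data.anthropic_beta_claude_tag_bundle.details.instructions != null

    updated_at = data.anthropic_beta_claude_tag_bundle.details.updated_at
  }
}
```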
