---
# generated by https://github.com/hashicorp/terraform-plugin-docs
page_title: "anthropic_beta_claude_tag_bundle_target Data Source - Anthropic"
subcategory: ""
description: |-
  One Bundle attached to one Slack channel or one Slack workspace. More target types may be added later.
---

# anthropic_beta_claude_tag_bundle_target (Data Source)

One Bundle attached to one Slack channel or one Slack workspace. More target types may be added later.
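
## Example Usage

A minimal sketch of reading one Bundle Target and exposing the time it was attached. It assumes the Anthropic provider is already installed and configured. The block label `example`, the output name, and both identifier values are hypothetical placeholders.

```terraform
# Assumes the provider is configured elsewhere in this module.
data "anthropic_beta_claude_tag_bundle_target" "example" {
  bundle_id = "capp_example" # hypothetical placeholder, replace with a real Bundle identifier
  target_id = "btgt_example" # hypothetical placeholder, replace with a real Bundle Target identifier
}

# Hypothetical output name. Exposes the read-only created_at attribute.
output "bundle_attached_at" {
  value = data.anthropic_beta_claude_tag_bundle_target.example.created_at
}
```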



<!-- schema generated by tfplugindocs -->
## Schema

### Required

- `bundle_id` (String) The Bundle's identifier, starting with `capp_`.
- `target_id` (String) The Bundle Target's identifier, starting with `btgt_`. The Attach Bundle and List Bundle Targets operations return it. It is never the identifier of the channel or workspace.
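
Because both arguments have a fixed prefix, one way to catch a channel or workspace identifier passed by mistake is to validate the inputs before the lookup. This sketch assumes Terraform 1.3 or later (for `startswith`) and an already configured provider. The variable names and the label `validated` are hypothetical.

```terraform
# Hypothetical variable. Rejects values without the Bundle prefix.
variable "bundle_id" {
  type = string

  validation {
    condition     = startswith(var.bundle_id, "capp_")
    error_message = "The bundle_id value must start with \"capp_\"."
  }
}

# Hypothetical variable. Rejects values without the Bundle Target prefix,
# such as a channel (slch_) or workspace (slws_) identifier.
variable "target_id" {
  type = string

  validation {
    condition     = startswith(var.target_id, "btgt_")
    error_message = "The target_id value must start with \"btgt_\"."
  }
}

data "anthropic_beta_claude_tag_bundle_target" "validated" {
  bundle_id = var.bundle_id
  target_id = var.target_id
}
```

The check covers only the prefix. It does not confirm that the Bundle or the Bundle Target exists.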

### Optional

- `betas` (List of String) Values to send in the `anthropic-beta` header, in addition to `experimental-claude-tag-2026-10-21` (always sent) and the provider's `betas`.
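
A short sketch of adding one extra header value for this lookup, assuming an already configured provider. The label `with_betas`, both identifiers, and the value `example-beta-value` are hypothetical placeholders, not real names.

```terraform
data "anthropic_beta_claude_tag_bundle_target" "with_betas" {
  bundle_id = "capp_example" # hypothetical placeholder
  target_id = "btgt_example" # hypothetical placeholder

  # Hypothetical value. Sent in the anthropic-beta header in addition to
  # experimental-claude-tag-2026-10-21 and the provider's betas.
  betas = ["example-beta-value"]
}
```

There is no need to list `experimental-claude-tag-2026-10-21` here, since it is always sent.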

### Read-Only

- `created_at` (String) Time the Bundle was attached.
- `id` (String) The Bundle Target's identifier, starting with `btgt_`. The Attach Bundle and List Bundle Targets operations return it. It is never the identifier of the channel or workspace.
- `slack_channel_id` (String) The identifier of the Slack channel the Bundle is attached to, starting with `slch_`. It is the channel object's `id`, not Slack's `channel_id`.
- `slack_workspace_id` (String) The identifier of the Slack workspace the Bundle is attached to, starting with `slws_`.
- `type` (String) The type of target the Bundle is attached to. Available values: "slack_channel", "slack_workspace".
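
Since a target is either a channel or a workspace, a configuration can branch on `type` to pick the relevant identifier. This sketch assumes that the attribute matching `type` is the one that holds the attached object's identifier, and that the provider is already configured. The label `attached`, the local and output names, and both identifier values are hypothetical.

```terraform
data "anthropic_beta_claude_tag_bundle_target" "attached" {
  bundle_id = "capp_example" # hypothetical placeholder
  target_id = "btgt_example" # hypothetical placeholder
}

locals {
  target = data.anthropic_beta_claude_tag_bundle_target.attached

  # Assumption: the attribute matching type holds the attached object's identifier.
  # Any other type yields null.
  slack_object_id = (
    local.target.type == "slack_channel" ? local.target.slack_channel_id :
    local.target.type == "slack_workspace" ? local.target.slack_workspace_id :
    null
  )
}

# Hypothetical output name.
output "slack_object_id" {
  value = local.slack_object_id
}
```

The `null` fallback avoids treating an unrecognized target type as a workspace if new types are added.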
