---
# generated by https://github.com/hashicorp/terraform-plugin-docs
page_title: "anthropic_beta_claude_tag_bundle_targets Data Source - Anthropic"
subcategory: ""
description: |-
  Lists the Slack channels and Slack workspaces that a Bundle is attached to.
---

# anthropic_beta_claude_tag_bundle_targets (Data Source)

Lists the Bundle Targets of a Bundle: the Slack channels and Slack workspaces it is attached to.

<!-- schema generated by tfplugindocs -->
## Schema

### Required

- `bundle_id` (String) The Bundle's identifier, starting with `capp_`.

### Optional

- `betas` (List of String) Values to send in the `anthropic-beta` header, in addition to `experimental-claude-tag-2026-10-21` (always sent) and the provider's `betas`.
- `max_items` (Number) Maximum number of items to fetch. If unset or 0, all items are fetched.
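
The arguments above might be combined as in this minimal sketch, which validates the `capp_` prefix and caps the number of fetched items. It assumes the Anthropic provider is already configured and that Terraform 1.3 or later is in use (for `startswith`). The variable, the `limited` label, the output name, the limit of 50, and the commented-out beta value are hypothetical.

```terraform
# Hypothetical input variable holding the Bundle's identifier.
variable "bundle_id" {
  type        = string
  description = "Identifier of the Bundle whose targets should be listed."

  validation {
    # Assumes Terraform 1.3+, which provides startswith().
    condition     = startswith(var.bundle_id, "capp_")
    error_message = "The bundle_id value must start with \"capp_\"."
  }
}

# "limited" is a hypothetical label.
data "anthropic_beta_claude_tag_bundle_targets" "limited" {
  bundle_id = var.bundle_id

  # Fetch at most 50 items (illustrative); omit or set to 0 to fetch all.
  max_items = 50

  # Extra anthropic-beta values; the one below is a hypothetical placeholder.
  # experimental-claude-tag-2026-10-21 is always sent and need not be listed.
  # betas = ["example-beta-value"]
}

# Hypothetical output: the number of items fetched, not the Bundle's total.
output "fetched_target_count" {
  value = length(data.anthropic_beta_claude_tag_bundle_targets.limited.items)
}
```

Because `max_items` caps the result, leave it unset when other configuration depends on seeing every target.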

### Read-Only

- `items` (Attributes List) The Bundle Targets returned by the data source. (see [below for nested schema](#nestedatt--items))

<a id="nestedatt--items"></a>
### Nested Schema for `items`

Read-Only:

- `created_at` (String) The time the Bundle was attached to this target.
- `id` (String) The Bundle Target's identifier, starting with `btgt_`. It is unique to each Bundle Target and stable: the same Bundle and target always produce the same identifier, even after the Bundle is detached and attached again. Treat the value as opaque.
- `slack_channel_id` (String) The identifier of the Slack channel the Bundle is attached to, starting with `slch_`. It is the channel object's `id`, not Slack's `channel_id`.
- `slack_workspace_id` (String) The identifier of the Slack workspace the Bundle is attached to, starting with `slws_`.
- `type` (String) The kind of target the Bundle is attached to. Available values: "slack_channel", "slack_workspace".
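
One way to consume these attributes is to split `items` by `type` and key the results by `id`, as in the sketch below. It assumes a configured Anthropic provider, and that `slack_channel_id` is populated for `slack_channel` items and `slack_workspace_id` for `slack_workspace` items. The `capp_example` identifier, the `all` label, and the local and output names are hypothetical.

```terraform
# "all" is a hypothetical label.
data "anthropic_beta_claude_tag_bundle_targets" "all" {
  # Hypothetical placeholder; use a real Bundle identifier.
  bundle_id = "capp_example"
}

# Local and output names below are hypothetical.
locals {
  targets = data.anthropic_beta_claude_tag_bundle_targets.all.items

  # Bundle Target id => channel object id (slch_...), not Slack's channel_id.
  # Assumption: slack_channel_id is set when type is "slack_channel".
  channels_by_target = {
    for t in local.targets : t.id => t.slack_channel_id
    if t.type == "slack_channel"
  }

  # Bundle Target id => workspace id (slws_...).
  # Assumption: slack_workspace_id is set when type is "slack_workspace".
  workspaces_by_target = {
    for t in local.targets : t.id => t.slack_workspace_id
    if t.type == "slack_workspace"
  }
}

output "channels_by_target" {
  value = local.channels_by_target
}

output "workspaces_by_target" {
  value = local.workspaces_by_target
}
```

Keying by `id` rather than by list position should keep the maps steady between runs, since `id` is unique and does not change when the Bundle is detached and attached again.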
