---
# generated by https://github.com/hashicorp/terraform-plugin-docs
page_title: "anthropic_beta_claude_tag_bundles Data Source - Anthropic"
subcategory: ""
description: |-
  
---

# anthropic_beta_claude_tag_bundles (Data Source)

Fetches Bundles and exposes them through the read-only `items` attribute.

<!-- schema generated by tfplugindocs -->
## Schema

### Optional

- `betas` (List of String) Values to send in the `anthropic-beta` header, in addition to `experimental-claude-tag-2026-10-21` (always sent) and the provider's `betas`.
- `max_items` (Number) Maximum number of items to fetch. If unset or 0, all items are fetched.
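
A minimal sketch of how these arguments might be set, assuming the `anthropic` provider is already configured elsewhere. The labels `all` and `limited`, the limit of 10, and the value `example-beta-flag` are hypothetical placeholders chosen for illustration.

```terraform
# Assumption: the anthropic provider is configured elsewhere in this module.

# No arguments: max_items is unset, so all items are fetched.
# The label "all" is a hypothetical name.
data "anthropic_beta_claude_tag_bundles" "all" {}

# The label "limited" is a hypothetical name.
data "anthropic_beta_claude_tag_bundles" "limited" {
  # Fetch at most 10 items (illustrative value).
  max_items = 10

  # Hypothetical placeholder, not a real beta value. It is sent alongside
  # experimental-claude-tag-2026-10-21 and the provider's betas.
  betas = ["example-beta-flag"]
}
```

Because `experimental-claude-tag-2026-10-21` is always sent, it does not need to appear in `betas`.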

### Read-Only

- `items` (Attributes List) The Bundles returned by the data source (see [below for nested schema](#nestedatt--items)).

<a id="nestedatt--items"></a>
### Nested Schema for `items`

Read-Only:

- `created_at` (String) Time the Bundle was created.
- `description` (String) What the Bundle is for. Null when it has none.
- `display_name` (String) The Bundle's name. Always set.
- `id` (String) The Bundle's identifier. Starts with `capp_`.
- `instructions` (String) Instructions for Claude, added to the instructions of every session that can use the Bundle. Null when it has none.
- `updated_at` (String) Time of the last change to the Bundle.
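
One way to consume these attributes is sketched here, assuming the `anthropic` provider is already configured. It indexes Bundles by `id` and handles the two attributes that can be null. The label `example`, the local and output names, and the fallback text `(no description)` are hypothetical.

```terraform
# Assumption: the anthropic provider is configured elsewhere in this module.
# The data source label and all local and output names are hypothetical.
data "anthropic_beta_claude_tag_bundles" "example" {}

locals {
  bundles = data.anthropic_beta_claude_tag_bundles.example.items

  # Map each Bundle's id to its display_name, which is always set.
  bundle_names_by_id = { for b in local.bundles : b.id => b.display_name }

  # description can be null, so substitute placeholder text in that case.
  bundle_descriptions_by_id = {
    for b in local.bundles :
    b.id => (b.description != null ? b.description : "(no description)")
  }

  # Keep only the ids of Bundles whose instructions are not null.
  bundle_ids_with_instructions = [
    for b in local.bundles : b.id if b.instructions != null
  ]
}

output "bundle_names_by_id" {
  value = local.bundle_names_by_id
}

output "bundle_descriptions_by_id" {
  value = local.bundle_descriptions_by_id
}

output "bundle_ids_with_instructions" {
  value = local.bundle_ids_with_instructions
}
```

The maps are keyed by `id` rather than `display_name` because the schema does not state that names are unique, and a `for` expression that produces duplicate keys fails unless it uses grouping mode (`...`).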
