---
# generated by https://github.com/hashicorp/terraform-plugin-docs
page_title: "anthropic_beta_claude_tag_slack_channel Data Source - Anthropic"
subcategory: ""
description: |-
  A Slack channel set up for Claude Tag. Returns the settings the channel stores or, with include_inherited, the settings that apply in it.
---

# anthropic_beta_claude_tag_slack_channel (Data Source)

A Slack channel set up for Claude Tag. Returns the settings the channel stores or, with `include_inherited`, the settings that apply in it.
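
A minimal sketch of reading one channel by its `id`, assuming the provider is configured elsewhere in the module. The variable, the `example` label, and the output name are hypothetical.

```terraform
# Hypothetical input: the channel's Claude Tag identifier (starts with slch_).
variable "channel_id" {
  type = string
}

# Assumes the provider is already configured in this module.
data "anthropic_beta_claude_tag_slack_channel" "example" {
  id = var.channel_id
}

# include_inherited is omitted, so these are the settings the channel stores.
output "stored_settings" {
  value = data.anthropic_beta_claude_tag_slack_channel.example.settings
}
```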



<!-- schema generated by tfplugindocs -->
## Schema

### Optional

- `betas` (List of String) Values to send in the `anthropic-beta` header, in addition to `experimental-claude-tag-2026-10-21` (always sent) and the provider's `betas`.
- `find_one_by` (Attributes) Looks up the channel by Slack's own identifiers. (see [below for nested schema](#nestedatt--find_one_by))
- `id` (String) The channel's identifier, starting with `slch_`.
- `include_inherited` (Boolean) When `true`, `settings` holds the values that apply in the channel after the settings levels above it are taken into account, and each member of `sources` names the level its value comes from. When `false` or omitted, `settings` holds only what the channel itself stores.
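
One way to see the effect of `include_inherited` is to read the same channel twice and compare a setting. This is a sketch, assuming a configured provider; the variables, labels, and output name are hypothetical.

```terraform
# Hypothetical inputs.
variable "channel_id" {
  type = string
}

variable "extra_betas" {
  type    = list(string)
  default = []
}

# What the channel itself stores.
data "anthropic_beta_claude_tag_slack_channel" "stored" {
  id    = var.channel_id
  betas = var.extra_betas # Sent in addition to the always-sent beta value.
}

# What applies once the levels above the channel are taken into account.
data "anthropic_beta_claude_tag_slack_channel" "effective" {
  id                = var.channel_id
  betas             = var.extra_betas
  include_inherited = true
}

output "model_comparison" {
  value = {
    stored    = data.anthropic_beta_claude_tag_slack_channel.stored.settings.model
    effective = data.anthropic_beta_claude_tag_slack_channel.effective.settings.model
  }
}
```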

### Read-Only

- `created_at` (String) Time the channel was set up, however it was set up. It stays the same as long as `id` does.
- `settings` (Attributes) What the channel itself stores or, with `include_inherited`, what applies in it. `sources` says where each value comes from. (see [below for nested schema](#nestedatt--settings))
- `slack` (Attributes) Slack's own identifiers for the channel. (see [below for nested schema](#nestedatt--slack))
- `sources` (Attributes) For each setting, the settings level its value in `settings` comes from. (see [below for nested schema](#nestedatt--sources))
- `updated_at` (String) Time Claude Tag's record of the channel last changed. It advances on every change to a setting and can also advance when data that no response exposes changes. A later value therefore means the channel should be read again, not that a setting changed. Attaching or detaching a Bundle does not advance it by itself.
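
Because `updated_at` can advance without any setting changing, a hash of `settings` may be a steadier trigger for dependent resources. A sketch, assuming Terraform 1.4 or later (for the built-in `terraform_data` resource); the variable and labels are hypothetical.

```terraform
# Hypothetical input.
variable "channel_id" {
  type = string
}

data "anthropic_beta_claude_tag_slack_channel" "watched" {
  id                = var.channel_id
  include_inherited = true
}

# Hypothetical marker resource, replaced only when the settings content changes.
# Assumes Terraform 1.4 or later.
resource "terraform_data" "settings_marker" {
  triggers_replace = sha256(jsonencode(data.anthropic_beta_claude_tag_slack_channel.watched.settings))
}
```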

<a id="nestedatt--find_one_by"></a>
### Nested Schema for `find_one_by`

Required:

- `slack_workspace_id` (String) Slack's identifier for the workspace whose channels to list, as in the channel object's `slack.workspace_id`. It is not the workspace object's `id`.

Optional:

- `slack_channel_id` (String) Slack's identifier for one channel in that workspace, as in the channel object's `slack.channel_id`. It is not the channel object's `id`. When it is set, `data` holds only that channel, or nothing if the channel is not set up.
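
When only Slack's identifiers are at hand, a lookup might look like this. It is a sketch that reuses the sample identifiers from this page as placeholders; the label is hypothetical.

```terraform
# Both values are Slack's own identifiers
# (placeholders here), not the slws_ or slch_ identifiers.
data "anthropic_beta_claude_tag_slack_channel" "by_slack_ids" {
  find_one_by = {
    slack_workspace_id = "T0123ABCD"
    slack_channel_id   = "C0456EFGH"
  }
}
```

Setting `slack_channel_id` narrows the match to at most one channel.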


<a id="nestedatt--settings"></a>
### Nested Schema for `settings`

Read-Only:

- `enabled` (Boolean) Whether Claude is on. The nearest settings level that sets it decides.
- `environment_id` (String) The environment Claude's sessions run in, starting with `env_`, or the identifier of a self-hosted runner pool, starting with `ccpool_`. The nearest settings level that sets it decides.
- `guest_policy` (Attributes) What Claude does in a channel while a Slack guest is in it. The nearest settings level that sets it decides. (see [below for nested schema](#nestedatt--settings--guest_policy))
- `instructions` (String) Instructions for Claude. Instructions accumulate: the text from every settings level that sets them is joined, broadest level first.
- `model` (String) The model Claude uses: a model identifier or the name of a model line. The nearest settings level that sets it decides. When none does, Claude uses the product's default model.
- `reply_mode` (Attributes) How Claude takes part in the channel. Only a channel stores a reply mode and no settings level passes one on, so it is always null on a workspace. On a channel, null means none is stored yet: Claude then follows the reply mode chosen in Slack, or `automatic` if none was chosen. A stored reply mode can be changed but never cleared. (see [below for nested schema](#nestedatt--settings--reply_mode))
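
Since the nearest level that sets `enabled` decides, checking whether Claude is on in a channel calls for the inherited view. A possible guard, assuming Terraform 1.2 or later (for `postcondition`); the variable, label, and message are hypothetical.

```terraform
# Hypothetical input.
variable "channel_id" {
  type = string
}

data "anthropic_beta_claude_tag_slack_channel" "guarded" {
  id                = var.channel_id
  include_inherited = true # Check the value that applies, not only the stored one.

  lifecycle {
    # Assumes Terraform 1.2 or later. Fails when enabled is false; Claude is on when nothing sets it.
    postcondition {
      condition     = self.settings.enabled != false
      error_message = "Claude is not enabled in this channel."
    }
  }
}
```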

<a id="nestedatt--settings--guest_policy"></a>
### Nested Schema for `settings.guest_policy`

Read-Only:

- `allow` (Attributes) (see [below for nested schema](#nestedatt--settings--guest_policy--allow))
- `channel_only` (Attributes) (see [below for nested schema](#nestedatt--settings--guest_policy--channel_only))
- `restrict` (Attributes) (see [below for nested schema](#nestedatt--settings--guest_policy--restrict))

<a id="nestedatt--settings--guest_policy--allow"></a>
### Nested Schema for `settings.guest_policy.allow`


<a id="nestedatt--settings--guest_policy--channel_only"></a>
### Nested Schema for `settings.guest_policy.channel_only`


<a id="nestedatt--settings--guest_policy--restrict"></a>
### Nested Schema for `settings.guest_policy.restrict`



<a id="nestedatt--settings--reply_mode"></a>
### Nested Schema for `settings.reply_mode`

Read-Only:

- `always_awake` (Attributes) (see [below for nested schema](#nestedatt--settings--reply_mode--always_awake))
- `automatic` (Attributes) (see [below for nested schema](#nestedatt--settings--reply_mode--automatic))
- `mention_only` (Attributes) (see [below for nested schema](#nestedatt--settings--reply_mode--mention_only))
- `thread` (Attributes) (see [below for nested schema](#nestedatt--settings--reply_mode--thread))
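
A null `reply_mode` does not always mean `automatic`, because a mode chosen in Slack takes precedence. The sketch here reports an explicit placeholder instead of guessing. The names and the `"unset"` string are hypothetical.

```terraform
# Hypothetical input.
variable "channel_id" {
  type = string
}

data "anthropic_beta_claude_tag_slack_channel" "replies" {
  id = var.channel_id
}

locals {
  reply_mode = data.anthropic_beta_claude_tag_slack_channel.replies.settings.reply_mode
}

# "unset" is a hypothetical placeholder for a channel that stores no mode.
output "stored_reply_mode" {
  value = local.reply_mode == null ? "unset" : jsonencode(local.reply_mode)
}
```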

<a id="nestedatt--settings--reply_mode--always_awake"></a>
### Nested Schema for `settings.reply_mode.always_awake`


<a id="nestedatt--settings--reply_mode--automatic"></a>
### Nested Schema for `settings.reply_mode.automatic`


<a id="nestedatt--settings--reply_mode--mention_only"></a>
### Nested Schema for `settings.reply_mode.mention_only`


<a id="nestedatt--settings--reply_mode--thread"></a>
### Nested Schema for `settings.reply_mode.thread`




<a id="nestedatt--slack"></a>
### Nested Schema for `slack`

Read-Only:

- `channel_id` (String) Slack's identifier for the channel, starting with `C` or `G`, such as `C0456EFGH`.
- `workspace_id` (String) Slack's identifier for the workspace the channel is in, starting with `T`, such as `T0123ABCD`.
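
These are the identifiers to hand to Slack itself. As an illustration, the sketch builds a link that opens the channel, assuming Slack's `slack://channel` deep-link format; the variable, label, local, and output name are hypothetical.

```terraform
# Hypothetical input.
variable "channel_id" {
  type = string
}

data "anthropic_beta_claude_tag_slack_channel" "linked" {
  id = var.channel_id
}

locals {
  slack = data.anthropic_beta_claude_tag_slack_channel.linked.slack
}

# Assumption: Slack's deep-link format takes the workspace as team and the channel as id.
output "slack_deep_link" {
  value = "slack://channel?team=${local.slack.workspace_id}&id=${local.slack.channel_id}"
}
```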


<a id="nestedatt--sources"></a>
### Nested Schema for `sources`

Read-Only:

- `enabled` (Attributes) The settings level `enabled` comes from. (see [below for nested schema](#nestedatt--sources--enabled))
- `environment_id` (Attributes) The settings level `environment_id` comes from. (see [below for nested schema](#nestedatt--sources--environment_id))
- `guest_policy` (Attributes) The settings level `guest_policy` comes from. (see [below for nested schema](#nestedatt--sources--guest_policy))
- `instructions` (Attributes List) Every settings level that contributes text to `instructions`, broadest first, in the order their text is joined. Empty when none does. (see [below for nested schema](#nestedatt--sources--instructions))
- `model` (Attributes) The settings level `model` comes from. (see [below for nested schema](#nestedatt--sources--model))
- `reply_mode` (Attributes) The settings level `reply_mode` comes from: the channel, when it stores one. With `include_inherited = true` and no stored mode, it is `default`. (see [below for nested schema](#nestedatt--sources--reply_mode))

<a id="nestedatt--sources--enabled"></a>
### Nested Schema for `sources.enabled`

Read-Only:

- `default` (Attributes) (see [below for nested schema](#nestedatt--sources--enabled--default))
- `slack_channel` (Attributes) (see [below for nested schema](#nestedatt--sources--enabled--slack_channel))
- `slack_default` (Attributes) (see [below for nested schema](#nestedatt--sources--enabled--slack_default))
- `slack_grid_channel` (Attributes) (see [below for nested schema](#nestedatt--sources--enabled--slack_grid_channel))
- `slack_parent_channel` (Attributes) (see [below for nested schema](#nestedatt--sources--enabled--slack_parent_channel))
- `slack_workspace` (Attributes) (see [below for nested schema](#nestedatt--sources--enabled--slack_workspace))

<a id="nestedatt--sources--enabled--default"></a>
### Nested Schema for `sources.enabled.default`


<a id="nestedatt--sources--enabled--slack_channel"></a>
### Nested Schema for `sources.enabled.slack_channel`

Read-Only:

- `slack_channel_id` (String) The channel's identifier, starting with `slch_`.


<a id="nestedatt--sources--enabled--slack_default"></a>
### Nested Schema for `sources.enabled.slack_default`


<a id="nestedatt--sources--enabled--slack_grid_channel"></a>
### Nested Schema for `sources.enabled.slack_grid_channel`

Read-Only:

- `slack` (Attributes) Slack's own identifiers for the channel under the other workspace that supplies the value. (see [below for nested schema](#nestedatt--sources--enabled--slack_grid_channel--slack))

<a id="nestedatt--sources--enabled--slack_grid_channel--slack"></a>
### Nested Schema for `sources.enabled.slack_grid_channel.slack`

Read-Only:

- `channel_id` (String) Slack's identifier for the channel, starting with `C` or `G`, such as `C0456EFGH`.
- `workspace_id` (String) Slack's identifier for the workspace the channel is in, starting with `T`, such as `T0123ABCD`.
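
These values are Slack's own identifiers, so they match what `find_one_by` expects. The sketch reads the channel under the other workspace when that is where `enabled` comes from, assuming the channel is set up there too; the variable, labels, local, and output name are hypothetical.

```terraform
# Hypothetical input.
variable "channel_id" {
  type = string
}

data "anthropic_beta_claude_tag_slack_channel" "local_view" {
  id                = var.channel_id
  include_inherited = true
}

locals {
  # Null unless enabled comes from slack_grid_channel.
  grid_slack = try(data.anthropic_beta_claude_tag_slack_channel.local_view.sources.enabled.slack_grid_channel.slack, null)
}

# Assumption: the channel is also set up under the other workspace.
data "anthropic_beta_claude_tag_slack_channel" "grid_view" {
  count = local.grid_slack == null ? 0 : 1

  find_one_by = {
    slack_workspace_id = local.grid_slack.workspace_id
    slack_channel_id   = local.grid_slack.channel_id
  }
}

# Null when no second lookup was made.
output "grid_channel_id" {
  value = one(data.anthropic_beta_claude_tag_slack_channel.grid_view[*].id)
}
```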



<a id="nestedatt--sources--enabled--slack_parent_channel"></a>
### Nested Schema for `sources.enabled.slack_parent_channel`

Read-Only:

- `slack_channel_id` (String) The parent channel's identifier, starting with `slch_`.
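
Despite its name, this `slack_channel_id` starts with `slch_`, so it fits the data source's `id` argument rather than `find_one_by.slack_channel_id`. A sketch of following it to the parent channel, assuming the member is null when the value comes from another level; the variable, labels, local, and output name are hypothetical.

```terraform
# Hypothetical input.
variable "channel_id" {
  type = string
}

data "anthropic_beta_claude_tag_slack_channel" "child" {
  id                = var.channel_id
  include_inherited = true
}

locals {
  # Assumption: slack_parent_channel is null unless enabled comes from the parent.
  parent_id = try(data.anthropic_beta_claude_tag_slack_channel.child.sources.enabled.slack_parent_channel.slack_channel_id, null)
}

# Read the parent only when it is the source of enabled.
data "anthropic_beta_claude_tag_slack_channel" "parent" {
  count = local.parent_id == null ? 0 : 1
  id    = local.parent_id
}

# Null when the parent was not read.
output "parent_enabled" {
  value = one(data.anthropic_beta_claude_tag_slack_channel.parent[*].settings.enabled)
}
```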


<a id="nestedatt--sources--enabled--slack_workspace"></a>
### Nested Schema for `sources.enabled.slack_workspace`

Read-Only:

- `slack_workspace_id` (String) The workspace's identifier, starting with `slws_`.



<a id="nestedatt--sources--environment_id"></a>
### Nested Schema for `sources.environment_id`

Read-Only:

- `default` (Attributes) (see [below for nested schema](#nestedatt--sources--environment_id--default))
- `slack_channel` (Attributes) (see [below for nested schema](#nestedatt--sources--environment_id--slack_channel))
- `slack_default` (Attributes) (see [below for nested schema](#nestedatt--sources--environment_id--slack_default))
- `slack_grid_channel` (Attributes) (see [below for nested schema](#nestedatt--sources--environment_id--slack_grid_channel))
- `slack_parent_channel` (Attributes) (see [below for nested schema](#nestedatt--sources--environment_id--slack_parent_channel))
- `slack_workspace` (Attributes) (see [below for nested schema](#nestedatt--sources--environment_id--slack_workspace))

<a id="nestedatt--sources--environment_id--default"></a>
### Nested Schema for `sources.environment_id.default`


<a id="nestedatt--sources--environment_id--slack_channel"></a>
### Nested Schema for `sources.environment_id.slack_channel`

Read-Only:

- `slack_channel_id` (String) The channel's identifier, starting with `slch_`.


<a id="nestedatt--sources--environment_id--slack_default"></a>
### Nested Schema for `sources.environment_id.slack_default`


<a id="nestedatt--sources--environment_id--slack_grid_channel"></a>
### Nested Schema for `sources.environment_id.slack_grid_channel`

Read-Only:

- `slack` (Attributes) Slack's own identifiers for the channel under the other workspace that supplies the value. (see [below for nested schema](#nestedatt--sources--environment_id--slack_grid_channel--slack))

<a id="nestedatt--sources--environment_id--slack_grid_channel--slack"></a>
### Nested Schema for `sources.environment_id.slack_grid_channel.slack`

Read-Only:

- `channel_id` (String) Slack's identifier for the channel, starting with `C` or `G`, such as `C0456EFGH`.
- `workspace_id` (String) Slack's identifier for the workspace the channel is in, starting with `T`, such as `T0123ABCD`.



<a id="nestedatt--sources--environment_id--slack_parent_channel"></a>
### Nested Schema for `sources.environment_id.slack_parent_channel`

Read-Only:

- `slack_channel_id` (String) The parent channel's identifier, starting with `slch_`.


<a id="nestedatt--sources--environment_id--slack_workspace"></a>
### Nested Schema for `sources.environment_id.slack_workspace`

Read-Only:

- `slack_workspace_id` (String) The workspace's identifier, starting with `slws_`.



<a id="nestedatt--sources--guest_policy"></a>
### Nested Schema for `sources.guest_policy`

Read-Only:

- `default` (Attributes) (see [below for nested schema](#nestedatt--sources--guest_policy--default))
- `slack_channel` (Attributes) (see [below for nested schema](#nestedatt--sources--guest_policy--slack_channel))
- `slack_default` (Attributes) (see [below for nested schema](#nestedatt--sources--guest_policy--slack_default))
- `slack_grid_channel` (Attributes) (see [below for nested schema](#nestedatt--sources--guest_policy--slack_grid_channel))
- `slack_parent_channel` (Attributes) (see [below for nested schema](#nestedatt--sources--guest_policy--slack_parent_channel))
- `slack_workspace` (Attributes) (see [below for nested schema](#nestedatt--sources--guest_policy--slack_workspace))

<a id="nestedatt--sources--guest_policy--default"></a>
### Nested Schema for `sources.guest_policy.default`


<a id="nestedatt--sources--guest_policy--slack_channel"></a>
### Nested Schema for `sources.guest_policy.slack_channel`

Read-Only:

- `slack_channel_id` (String) The channel's identifier, starting with `slch_`.


<a id="nestedatt--sources--guest_policy--slack_default"></a>
### Nested Schema for `sources.guest_policy.slack_default`


<a id="nestedatt--sources--guest_policy--slack_grid_channel"></a>
### Nested Schema for `sources.guest_policy.slack_grid_channel`

Read-Only:

- `slack` (Attributes) Slack's own identifiers for the channel under the other workspace that supplies the value. (see [below for nested schema](#nestedatt--sources--guest_policy--slack_grid_channel--slack))

<a id="nestedatt--sources--guest_policy--slack_grid_channel--slack"></a>
### Nested Schema for `sources.guest_policy.slack_grid_channel.slack`

Read-Only:

- `channel_id` (String) Slack's identifier for the channel, starting with `C` or `G`, such as `C0456EFGH`.
- `workspace_id` (String) Slack's identifier for the workspace the channel is in, starting with `T`, such as `T0123ABCD`.



<a id="nestedatt--sources--guest_policy--slack_parent_channel"></a>
### Nested Schema for `sources.guest_policy.slack_parent_channel`

Read-Only:

- `slack_channel_id` (String) The parent channel's identifier, starting with `slch_`.


<a id="nestedatt--sources--guest_policy--slack_workspace"></a>
### Nested Schema for `sources.guest_policy.slack_workspace`

Read-Only:

- `slack_workspace_id` (String) The workspace's identifier, starting with `slws_`.



<a id="nestedatt--sources--instructions"></a>
### Nested Schema for `sources.instructions`

Read-Only:

- `default` (Attributes) (see [below for nested schema](#nestedatt--sources--instructions--default))
- `slack_channel` (Attributes) (see [below for nested schema](#nestedatt--sources--instructions--slack_channel))
- `slack_default` (Attributes) (see [below for nested schema](#nestedatt--sources--instructions--slack_default))
- `slack_grid_channel` (Attributes) (see [below for nested schema](#nestedatt--sources--instructions--slack_grid_channel))
- `slack_parent_channel` (Attributes) (see [below for nested schema](#nestedatt--sources--instructions--slack_parent_channel))
- `slack_workspace` (Attributes) (see [below for nested schema](#nestedatt--sources--instructions--slack_workspace))
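
Unlike the other sources, `sources.instructions` is a list with one entry per contributing level. A sketch of listing those levels in join order, assuming each entry has one non-null member; the variable, label, and output name are hypothetical.

```terraform
# Hypothetical input.
variable "channel_id" {
  type = string
}

data "anthropic_beta_claude_tag_slack_channel" "instructed" {
  id                = var.channel_id
  include_inherited = true
}

# Broadest level first; empty when no level contributes text.
# Assumption: each entry has a single non-null member naming its level.
output "instruction_levels" {
  value = [
    for entry in data.anthropic_beta_claude_tag_slack_channel.instructed.sources.instructions :
    one([for level, value in entry : level if value != null])
  ]
}
```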

<a id="nestedatt--sources--instructions--default"></a>
### Nested Schema for `sources.instructions.default`


<a id="nestedatt--sources--instructions--slack_channel"></a>
### Nested Schema for `sources.instructions.slack_channel`

Read-Only:

- `slack_channel_id` (String) The channel's identifier, starting with `slch_`.


<a id="nestedatt--sources--instructions--slack_default"></a>
### Nested Schema for `sources.instructions.slack_default`


<a id="nestedatt--sources--instructions--slack_grid_channel"></a>
### Nested Schema for `sources.instructions.slack_grid_channel`

Read-Only:

- `slack` (Attributes) Slack's own identifiers for the channel under the other workspace that contributes the text. (see [below for nested schema](#nestedatt--sources--instructions--slack_grid_channel--slack))

<a id="nestedatt--sources--instructions--slack_grid_channel--slack"></a>
### Nested Schema for `sources.instructions.slack_grid_channel.slack`

Read-Only:

- `channel_id` (String) Slack's identifier for the channel, starting with `C` or `G`, such as `C0456EFGH`.
- `workspace_id` (String) Slack's identifier for the workspace the channel is in, starting with `T`, such as `T0123ABCD`.



<a id="nestedatt--sources--instructions--slack_parent_channel"></a>
### Nested Schema for `sources.instructions.slack_parent_channel`

Read-Only:

- `slack_channel_id` (String) The parent channel's identifier, starting with `slch_`.


<a id="nestedatt--sources--instructions--slack_workspace"></a>
### Nested Schema for `sources.instructions.slack_workspace`

Read-Only:

- `slack_workspace_id` (String) The workspace's identifier, starting with `slws_`.



<a id="nestedatt--sources--model"></a>
### Nested Schema for `sources.model`

Read-Only:

- `default` (Attributes) (see [below for nested schema](#nestedatt--sources--model--default))
- `slack_channel` (Attributes) (see [below for nested schema](#nestedatt--sources--model--slack_channel))
- `slack_default` (Attributes) (see [below for nested schema](#nestedatt--sources--model--slack_default))
- `slack_grid_channel` (Attributes) (see [below for nested schema](#nestedatt--sources--model--slack_grid_channel))
- `slack_parent_channel` (Attributes) (see [below for nested schema](#nestedatt--sources--model--slack_parent_channel))
- `slack_workspace` (Attributes) (see [below for nested schema](#nestedatt--sources--model--slack_workspace))

<a id="nestedatt--sources--model--default"></a>
### Nested Schema for `sources.model.default`


<a id="nestedatt--sources--model--slack_channel"></a>
### Nested Schema for `sources.model.slack_channel`

Read-Only:

- `slack_channel_id` (String) The channel's identifier, starting with `slch_`.


<a id="nestedatt--sources--model--slack_default"></a>
### Nested Schema for `sources.model.slack_default`


<a id="nestedatt--sources--model--slack_grid_channel"></a>
### Nested Schema for `sources.model.slack_grid_channel`

Read-Only:

- `slack` (Attributes) Slack's own identifiers for the channel under the other workspace that supplies the value. (see [below for nested schema](#nestedatt--sources--model--slack_grid_channel--slack))

<a id="nestedatt--sources--model--slack_grid_channel--slack"></a>
### Nested Schema for `sources.model.slack_grid_channel.slack`

Read-Only:

- `channel_id` (String) Slack's identifier for the channel, starting with `C` or `G`, such as `C0456EFGH`.
- `workspace_id` (String) Slack's identifier for the workspace the channel is in, starting with `T`, such as `T0123ABCD`.



<a id="nestedatt--sources--model--slack_parent_channel"></a>
### Nested Schema for `sources.model.slack_parent_channel`

Read-Only:

- `slack_channel_id` (String) The parent channel's identifier, starting with `slch_`.


<a id="nestedatt--sources--model--slack_workspace"></a>
### Nested Schema for `sources.model.slack_workspace`

Read-Only:

- `slack_workspace_id` (String) The workspace's identifier, starting with `slws_`.



<a id="nestedatt--sources--reply_mode"></a>
### Nested Schema for `sources.reply_mode`

Read-Only:

- `default` (Attributes) (see [below for nested schema](#nestedatt--sources--reply_mode--default))
- `slack_channel` (Attributes) (see [below for nested schema](#nestedatt--sources--reply_mode--slack_channel))
- `slack_default` (Attributes) (see [below for nested schema](#nestedatt--sources--reply_mode--slack_default))
- `slack_grid_channel` (Attributes) (see [below for nested schema](#nestedatt--sources--reply_mode--slack_grid_channel))
- `slack_parent_channel` (Attributes) (see [below for nested schema](#nestedatt--sources--reply_mode--slack_parent_channel))
- `slack_workspace` (Attributes) (see [below for nested schema](#nestedatt--sources--reply_mode--slack_workspace))

<a id="nestedatt--sources--reply_mode--default"></a>
### Nested Schema for `sources.reply_mode.default`


<a id="nestedatt--sources--reply_mode--slack_channel"></a>
### Nested Schema for `sources.reply_mode.slack_channel`

Read-Only:

- `slack_channel_id` (String) The channel's identifier, starting with `slch_`.


<a id="nestedatt--sources--reply_mode--slack_default"></a>
### Nested Schema for `sources.reply_mode.slack_default`


<a id="nestedatt--sources--reply_mode--slack_grid_channel"></a>
### Nested Schema for `sources.reply_mode.slack_grid_channel`

Read-Only:

- `slack` (Attributes) Slack's own identifiers for the channel under that other workspace. (see [below for nested schema](#nestedatt--sources--reply_mode--slack_grid_channel--slack))

<a id="nestedatt--sources--reply_mode--slack_grid_channel--slack"></a>
### Nested Schema for `sources.reply_mode.slack_grid_channel.slack`

Read-Only:

- `channel_id` (String) Slack's identifier for the channel, starting with `C` or `G`, such as `C0456EFGH`.
- `workspace_id` (String) Slack's identifier for the workspace the channel is in, starting with `T`, such as `T0123ABCD`.



<a id="nestedatt--sources--reply_mode--slack_parent_channel"></a>
### Nested Schema for `sources.reply_mode.slack_parent_channel`

Read-Only:

- `slack_channel_id` (String) The parent channel's identifier, starting with `slch_`.


<a id="nestedatt--sources--reply_mode--slack_workspace"></a>
### Nested Schema for `sources.reply_mode.slack_workspace`

Read-Only:

- `slack_workspace_id` (String) The workspace's identifier, starting with `slws_`.
