---
# generated by https://github.com/hashicorp/terraform-plugin-docs
page_title: "anthropic_beta_claude_tag_slack_channels Data Source - Anthropic"
subcategory: ""
description: |-
  Lists the Slack channels set up for Claude Tag in one Slack workspace.
---

# anthropic_beta_claude_tag_slack_channels (Data Source)

Lists the Slack channels set up for Claude Tag in one Slack workspace.





<!-- schema generated by tfplugindocs -->
## Schema

### Required

- `slack_workspace_id` (String) The Slack workspace whose channels to list. Use Slack's identifier for the workspace (as in the channel object's `slack.workspace_id`), not the workspace object's `id`.
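
A minimal sketch that sets only the required argument, assuming the provider is configured elsewhere. The label `all`, the output name, and the workspace identifier are placeholders.

```terraform
# Assumption: the provider and its credentials are configured elsewhere.
data "anthropic_beta_claude_tag_slack_channels" "all" {
  # Placeholder. Slack's workspace identifier (T...), not the slws_ identifier.
  slack_workspace_id = "T0123ABCD"
}

# Number of channels the data source returned.
output "channel_count" {
  value = length(data.anthropic_beta_claude_tag_slack_channels.all.items)
}
```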

### Optional

- `betas` (List of String) Values to send in the `anthropic-beta` header, in addition to `experimental-claude-tag-2026-10-21` (always sent) and the provider's `betas`.
- `include_inherited` (Boolean) When `true`, `settings` holds the values that apply in each channel once the settings levels above it are taken into account, and every member of `sources` names the level its value comes from. When `false` or unset, `settings` holds only what each channel itself stores.
- `max_items` (Number) Maximum number of items to fetch. If unset or 0, all items are fetched.
- `slack_channel_id` (String) Slack's identifier for one channel of that workspace, as in the channel object's `slack.channel_id`. It is not the channel object's `id`. With it `data` holds that channel alone, or nothing when the channel is not set up.
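
A sketch of looking up a single channel together with its inherited settings, assuming the provider is configured elsewhere. The label `single`, the output name, and both Slack identifiers are placeholders.

```terraform
# Assumption: the provider and its credentials are configured elsewhere.
data "anthropic_beta_claude_tag_slack_channels" "single" {
  slack_workspace_id = "T0123ABCD" # placeholder
  slack_channel_id   = "C0456EFGH" # placeholder; Slack's identifier, not slch_
  include_inherited  = true        # report the values that apply in the channel
}

# one() returns the only element, or null when the list is empty.
output "channel" {
  value = one(data.anthropic_beta_claude_tag_slack_channels.single.items)
}
```

Using `one()` instead of `items[0]` avoids an index error when the channel is not set up.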

### Read-Only

- `items` (Attributes List) The channels returned by the data source. (see [below for nested schema](#nestedatt--items))

<a id="nestedatt--items"></a>
### Nested Schema for `items`

Read-Only:

- `created_at` (String) Time the channel was set up, regardless of how it was set up. It stays the same for as long as `id` does.
- `id` (String) The channel's identifier, starting with `slch_`. It stays the same for as long as the channel is set up, with one exception: a channel that is not configured can get a new one. A channel that is removed and set up again also gets a new one. The old identifier keeps returning 404; look the channel up by its Slack identifiers to get the new one.
- `settings` (Attributes) What the channel itself stores or, with `include_inherited`, what applies in it. `sources` shows which level each value comes from. (see [below for nested schema](#nestedatt--items--settings))
- `slack` (Attributes) Slack's own identifiers for the channel. (see [below for nested schema](#nestedatt--items--slack))
- `sources` (Attributes) For each setting, the settings level its value in `settings` comes from. (see [below for nested schema](#nestedatt--items--sources))
- `updated_at` (String) Time Claude Tag's record of the channel last changed. It advances on every change to a setting, and can also advance when data that no response exposes changes. A later value therefore means the channel should be read again, not that a setting changed. Attaching or detaching a Bundle does not by itself advance it.
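
Because `id` can change, one option is to resolve it from the Slack identifiers each time instead of hard-coding it. This sketch assumes Slack channel identifiers are unique within the listed workspace; the label, local, and output names and the identifiers are placeholders.

```terraform
data "anthropic_beta_claude_tag_slack_channels" "lookup" {
  slack_workspace_id = "T0123ABCD" # placeholder
}

locals {
  # Maps Slack's channel identifier to the current slch_ identifier.
  # Assumption: slack.channel_id is unique within the workspace.
  channel_ids = {
    for ch in data.anthropic_beta_claude_tag_slack_channels.lookup.items :
    ch.slack.channel_id => ch.id
  }
}

# Null when the placeholder channel is not in the list.
output "current_channel_id" {
  value = try(local.channel_ids["C0456EFGH"], null)
}
```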

<a id="nestedatt--items--settings"></a>
### Nested Schema for `items.settings`

Read-Only:

- `enabled` (Boolean) Whether Claude is on. The nearest settings level that sets it decides.
- `environment_id` (String) The environment Claude's sessions run in, starting with `env_`, or the identifier of a self-hosted runner pool, starting with `ccpool_`. The nearest settings level that sets it decides.
- `guest_policy` (Attributes) What Claude does in a channel while a Slack guest is in it. The nearest settings level that sets it decides. (see [below for nested schema](#nestedatt--items--settings--guest_policy))
- `instructions` (String) Instructions for Claude. Instructions accumulate: the text from every settings level that sets them is joined, broadest first.
- `model` (String) The model Claude uses: a model identifier or the name of a model line. The nearest settings level that sets it decides. When none does, Claude uses the product's default model.
- `reply_mode` (Attributes) How Claude takes part in the channel. Only a channel stores a reply mode and no settings level passes one down, so it is always null on a workspace. Null on a channel means the channel stores none yet: Claude then follows the reply mode chosen in Slack or, if none was chosen, `automatic`. A stored reply mode can be changed but never cleared. (see [below for nested schema](#nestedatt--items--settings--reply_mode))
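
To see how inheritance affects `settings`, a sketch like the following reads the workspace twice and reports the effective `model` of each channel that does not store one. It assumes a setting a channel does not store is returned as null; the labels, names, and workspace identifier are placeholders.

```terraform
# What each channel itself stores.
data "anthropic_beta_claude_tag_slack_channels" "stored" {
  slack_workspace_id = "T0123ABCD" # placeholder
}

# What applies in each channel once higher settings levels are included.
data "anthropic_beta_claude_tag_slack_channels" "effective" {
  slack_workspace_id = "T0123ABCD" # placeholder
  include_inherited  = true
}

locals {
  stored_models = {
    for ch in data.anthropic_beta_claude_tag_slack_channels.stored.items :
    ch.slack.channel_id => ch.settings.model
  }
}

# Assumption: a model the channel does not store is null in the "stored" read.
output "models_not_set_on_channel" {
  value = {
    for ch in data.anthropic_beta_claude_tag_slack_channels.effective.items :
    ch.slack.channel_id => ch.settings.model
    if try(local.stored_models[ch.slack.channel_id], null) == null
  }
}
```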

<a id="nestedatt--items--settings--guest_policy"></a>
### Nested Schema for `items.settings.guest_policy`

Read-Only:

- `allow` (Attributes) (see [below for nested schema](#nestedatt--items--settings--guest_policy--allow))
- `channel_only` (Attributes) (see [below for nested schema](#nestedatt--items--settings--guest_policy--channel_only))
- `restrict` (Attributes) (see [below for nested schema](#nestedatt--items--settings--guest_policy--restrict))
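
These three members have no attributes of their own, so the policy appears to be expressed by which member is present. A minimal sketch that turns this into a name, assuming at most one member is non-null; the label, output name, and workspace identifier are placeholders.

```terraform
data "anthropic_beta_claude_tag_slack_channels" "guests" {
  slack_workspace_id = "T0123ABCD" # placeholder
  include_inherited  = true
}

# Maps each Slack channel to the name of its non-null guest_policy member.
# Assumption: at most one member is non-null (one() fails if there are more).
output "guest_policies" {
  value = {
    for ch in data.anthropic_beta_claude_tag_slack_channels.guests.items :
    ch.slack.channel_id => (
      ch.settings.guest_policy == null
      ? null
      : one([for name, v in ch.settings.guest_policy : name if v != null])
    )
  }
}
```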

<a id="nestedatt--items--settings--guest_policy--allow"></a>
### Nested Schema for `items.settings.guest_policy.allow`


<a id="nestedatt--items--settings--guest_policy--channel_only"></a>
### Nested Schema for `items.settings.guest_policy.channel_only`


<a id="nestedatt--items--settings--guest_policy--restrict"></a>
### Nested Schema for `items.settings.guest_policy.restrict`



<a id="nestedatt--items--settings--reply_mode"></a>
### Nested Schema for `items.settings.reply_mode`

Read-Only:

- `always_awake` (Attributes) (see [below for nested schema](#nestedatt--items--settings--reply_mode--always_awake))
- `automatic` (Attributes) (see [below for nested schema](#nestedatt--items--settings--reply_mode--automatic))
- `mention_only` (Attributes) (see [below for nested schema](#nestedatt--items--settings--reply_mode--mention_only))
- `thread` (Attributes) (see [below for nested schema](#nestedatt--items--settings--reply_mode--thread))
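
A sketch of filtering channels by their stored reply mode, assuming the chosen mode is the non-null member of `reply_mode`. The label, output names, and workspace identifier are placeholders.

```terraform
# include_inherited is left unset, so settings holds only stored values.
data "anthropic_beta_claude_tag_slack_channels" "modes" {
  slack_workspace_id = "T0123ABCD" # placeholder
}

# Assumption: mention_only is non-null only when it is the stored mode.
# try() covers channels whose reply_mode is null.
output "mention_only_channels" {
  value = [
    for ch in data.anthropic_beta_claude_tag_slack_channels.modes.items :
    ch.slack.channel_id
    if try(ch.settings.reply_mode.mention_only, null) != null
  ]
}

# Channels that store no reply mode yet.
output "channels_without_stored_mode" {
  value = [
    for ch in data.anthropic_beta_claude_tag_slack_channels.modes.items :
    ch.slack.channel_id
    if ch.settings.reply_mode == null
  ]
}
```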

<a id="nestedatt--items--settings--reply_mode--always_awake"></a>
### Nested Schema for `items.settings.reply_mode.always_awake`


<a id="nestedatt--items--settings--reply_mode--automatic"></a>
### Nested Schema for `items.settings.reply_mode.automatic`


<a id="nestedatt--items--settings--reply_mode--mention_only"></a>
### Nested Schema for `items.settings.reply_mode.mention_only`


<a id="nestedatt--items--settings--reply_mode--thread"></a>
### Nested Schema for `items.settings.reply_mode.thread`




<a id="nestedatt--items--slack"></a>
### Nested Schema for `items.slack`

Read-Only:

- `channel_id` (String) Slack's identifier for the channel, starting with `C` or `G`, such as `C0456EFGH`.
- `workspace_id` (String) Slack's identifier for the workspace the channel is in, starting with `T`, such as `T0123ABCD`.


<a id="nestedatt--items--sources"></a>
### Nested Schema for `items.sources`

Read-Only:

- `enabled` (Attributes) The settings level `enabled` comes from. (see [below for nested schema](#nestedatt--items--sources--enabled))
- `environment_id` (Attributes) The settings level `environment_id` comes from. (see [below for nested schema](#nestedatt--items--sources--environment_id))
- `guest_policy` (Attributes) The settings level `guest_policy` comes from. (see [below for nested schema](#nestedatt--items--sources--guest_policy))
- `instructions` (Attributes List) Every settings level that contributes text to `instructions`, broadest first, in the order their text is joined. Empty when none does. (see [below for nested schema](#nestedatt--items--sources--instructions))
- `model` (Attributes) The settings level `model` comes from. (see [below for nested schema](#nestedatt--items--sources--model))
- `reply_mode` (Attributes) The settings level `reply_mode` comes from: the channel, when it stores one. With `include_inherited = true` and no stored mode, it is `default`. (see [below for nested schema](#nestedatt--items--sources--reply_mode))
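
The single-valued members of `sources` share the same shape, so one expression can report the level behind each of them. This sketch assumes each one has exactly one non-null member naming the level; the label, local, output name, and identifiers are placeholders.

```terraform
data "anthropic_beta_claude_tag_slack_channels" "origin" {
  slack_workspace_id = "T0123ABCD" # placeholder
  slack_channel_id   = "C0456EFGH" # placeholder
  include_inherited  = true
}

locals {
  # Null when the channel is not set up.
  origin_channel = one(data.anthropic_beta_claude_tag_slack_channels.origin.items)
}

# Maps each setting to the name of its level, such as "slack_workspace".
# Assumption: one member per setting is non-null; try() yields null otherwise.
output "setting_levels" {
  value = {
    for setting in ["enabled", "environment_id", "guest_policy", "model", "reply_mode"] :
    setting => try(
      one([for level, v in local.origin_channel.sources[setting] : level if v != null]),
      null
    )
  }
}
```

`instructions` is left out because it is a list of levels rather than a single level.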

<a id="nestedatt--items--sources--enabled"></a>
### Nested Schema for `items.sources.enabled`

Read-Only:

- `default` (Attributes) (see [below for nested schema](#nestedatt--items--sources--enabled--default))
- `slack_channel` (Attributes) (see [below for nested schema](#nestedatt--items--sources--enabled--slack_channel))
- `slack_default` (Attributes) (see [below for nested schema](#nestedatt--items--sources--enabled--slack_default))
- `slack_grid_channel` (Attributes) (see [below for nested schema](#nestedatt--items--sources--enabled--slack_grid_channel))
- `slack_parent_channel` (Attributes) (see [below for nested schema](#nestedatt--items--sources--enabled--slack_parent_channel))
- `slack_workspace` (Attributes) (see [below for nested schema](#nestedatt--items--sources--enabled--slack_workspace))
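
Some levels also carry an identifier. A minimal sketch that finds channels whose `enabled` value comes from the workspace, assuming `slack_workspace` is non-null only in that case; the label, output name, and workspace identifier are placeholders.

```terraform
data "anthropic_beta_claude_tag_slack_channels" "enabled_origin" {
  slack_workspace_id = "T0123ABCD" # placeholder
  include_inherited  = true
}

# Maps each matching Slack channel to the slws_ identifier of its source.
# Assumption: slack_workspace is null when another level supplies the value.
output "enabled_by_workspace" {
  value = {
    for ch in data.anthropic_beta_claude_tag_slack_channels.enabled_origin.items :
    ch.slack.channel_id => ch.sources.enabled.slack_workspace.slack_workspace_id
    if try(ch.sources.enabled.slack_workspace, null) != null
  }
}
```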

<a id="nestedatt--items--sources--enabled--default"></a>
### Nested Schema for `items.sources.enabled.default`


<a id="nestedatt--items--sources--enabled--slack_channel"></a>
### Nested Schema for `items.sources.enabled.slack_channel`

Read-Only:

- `slack_channel_id` (String) The channel's identifier, starting with `slch_`.


<a id="nestedatt--items--sources--enabled--slack_default"></a>
### Nested Schema for `items.sources.enabled.slack_default`


<a id="nestedatt--items--sources--enabled--slack_grid_channel"></a>
### Nested Schema for `items.sources.enabled.slack_grid_channel`

Read-Only:

- `slack` (Attributes) Slack's own identifiers for the channel under that other workspace. (see [below for nested schema](#nestedatt--items--sources--enabled--slack_grid_channel--slack))

<a id="nestedatt--items--sources--enabled--slack_grid_channel--slack"></a>
### Nested Schema for `items.sources.enabled.slack_grid_channel.slack`

Read-Only:

- `channel_id` (String) Slack's identifier for the channel, starting with `C` or `G`, such as `C0456EFGH`.
- `workspace_id` (String) Slack's identifier for the workspace the channel is in, starting with `T`, such as `T0123ABCD`.



<a id="nestedatt--items--sources--enabled--slack_parent_channel"></a>
### Nested Schema for `items.sources.enabled.slack_parent_channel`

Read-Only:

- `slack_channel_id` (String) The parent channel's identifier, starting with `slch_`.


<a id="nestedatt--items--sources--enabled--slack_workspace"></a>
### Nested Schema for `items.sources.enabled.slack_workspace`

Read-Only:

- `slack_workspace_id` (String) The workspace's identifier, starting with `slws_`.



<a id="nestedatt--items--sources--environment_id"></a>
### Nested Schema for `items.sources.environment_id`

Read-Only:

- `default` (Attributes) (see [below for nested schema](#nestedatt--items--sources--environment_id--default))
- `slack_channel` (Attributes) (see [below for nested schema](#nestedatt--items--sources--environment_id--slack_channel))
- `slack_default` (Attributes) (see [below for nested schema](#nestedatt--items--sources--environment_id--slack_default))
- `slack_grid_channel` (Attributes) (see [below for nested schema](#nestedatt--items--sources--environment_id--slack_grid_channel))
- `slack_parent_channel` (Attributes) (see [below for nested schema](#nestedatt--items--sources--environment_id--slack_parent_channel))
- `slack_workspace` (Attributes) (see [below for nested schema](#nestedatt--items--sources--environment_id--slack_workspace))

<a id="nestedatt--items--sources--environment_id--default"></a>
### Nested Schema for `items.sources.environment_id.default`


<a id="nestedatt--items--sources--environment_id--slack_channel"></a>
### Nested Schema for `items.sources.environment_id.slack_channel`

Read-Only:

- `slack_channel_id` (String) The channel's identifier, starting with `slch_`.


<a id="nestedatt--items--sources--environment_id--slack_default"></a>
### Nested Schema for `items.sources.environment_id.slack_default`


<a id="nestedatt--items--sources--environment_id--slack_grid_channel"></a>
### Nested Schema for `items.sources.environment_id.slack_grid_channel`

Read-Only:

- `slack` (Attributes) Slack's own identifiers for the channel under that other workspace. (see [below for nested schema](#nestedatt--items--sources--environment_id--slack_grid_channel--slack))

<a id="nestedatt--items--sources--environment_id--slack_grid_channel--slack"></a>
### Nested Schema for `items.sources.environment_id.slack_grid_channel.slack`

Read-Only:

- `channel_id` (String) Slack's identifier for the channel, starting with `C` or `G`, such as `C0456EFGH`.
- `workspace_id` (String) Slack's identifier for the workspace the channel is in, starting with `T`, such as `T0123ABCD`.



<a id="nestedatt--items--sources--environment_id--slack_parent_channel"></a>
### Nested Schema for `items.sources.environment_id.slack_parent_channel`

Read-Only:

- `slack_channel_id` (String) The parent channel's identifier, starting with `slch_`.


<a id="nestedatt--items--sources--environment_id--slack_workspace"></a>
### Nested Schema for `items.sources.environment_id.slack_workspace`

Read-Only:

- `slack_workspace_id` (String) The workspace's identifier, starting with `slws_`.



<a id="nestedatt--items--sources--guest_policy"></a>
### Nested Schema for `items.sources.guest_policy`

Read-Only:

- `default` (Attributes) (see [below for nested schema](#nestedatt--items--sources--guest_policy--default))
- `slack_channel` (Attributes) (see [below for nested schema](#nestedatt--items--sources--guest_policy--slack_channel))
- `slack_default` (Attributes) (see [below for nested schema](#nestedatt--items--sources--guest_policy--slack_default))
- `slack_grid_channel` (Attributes) (see [below for nested schema](#nestedatt--items--sources--guest_policy--slack_grid_channel))
- `slack_parent_channel` (Attributes) (see [below for nested schema](#nestedatt--items--sources--guest_policy--slack_parent_channel))
- `slack_workspace` (Attributes) (see [below for nested schema](#nestedatt--items--sources--guest_policy--slack_workspace))

<a id="nestedatt--items--sources--guest_policy--default"></a>
### Nested Schema for `items.sources.guest_policy.default`


<a id="nestedatt--items--sources--guest_policy--slack_channel"></a>
### Nested Schema for `items.sources.guest_policy.slack_channel`

Read-Only:

- `slack_channel_id` (String) The channel's identifier, starting with `slch_`.


<a id="nestedatt--items--sources--guest_policy--slack_default"></a>
### Nested Schema for `items.sources.guest_policy.slack_default`


<a id="nestedatt--items--sources--guest_policy--slack_grid_channel"></a>
### Nested Schema for `items.sources.guest_policy.slack_grid_channel`

Read-Only:

- `slack` (Attributes) Slack's own identifiers for the channel under that other workspace. (see [below for nested schema](#nestedatt--items--sources--guest_policy--slack_grid_channel--slack))

<a id="nestedatt--items--sources--guest_policy--slack_grid_channel--slack"></a>
### Nested Schema for `items.sources.guest_policy.slack_grid_channel.slack`

Read-Only:

- `channel_id` (String) Slack's identifier for the channel, starting with `C` or `G`, such as `C0456EFGH`.
- `workspace_id` (String) Slack's identifier for the workspace the channel is in, starting with `T`, such as `T0123ABCD`.



<a id="nestedatt--items--sources--guest_policy--slack_parent_channel"></a>
### Nested Schema for `items.sources.guest_policy.slack_parent_channel`

Read-Only:

- `slack_channel_id` (String) The parent channel's identifier, starting with `slch_`.


<a id="nestedatt--items--sources--guest_policy--slack_workspace"></a>
### Nested Schema for `items.sources.guest_policy.slack_workspace`

Read-Only:

- `slack_workspace_id` (String) The workspace's identifier, starting with `slws_`.



<a id="nestedatt--items--sources--instructions"></a>
### Nested Schema for `items.sources.instructions`

Read-Only:

- `default` (Attributes) (see [below for nested schema](#nestedatt--items--sources--instructions--default))
- `slack_channel` (Attributes) (see [below for nested schema](#nestedatt--items--sources--instructions--slack_channel))
- `slack_default` (Attributes) (see [below for nested schema](#nestedatt--items--sources--instructions--slack_default))
- `slack_grid_channel` (Attributes) (see [below for nested schema](#nestedatt--items--sources--instructions--slack_grid_channel))
- `slack_parent_channel` (Attributes) (see [below for nested schema](#nestedatt--items--sources--instructions--slack_parent_channel))
- `slack_workspace` (Attributes) (see [below for nested schema](#nestedatt--items--sources--instructions--slack_workspace))
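
Since `sources.instructions` is a list ordered broadest first, a sketch like this lists the contributing levels in the order their text is joined. It assumes each list element has exactly one non-null member; the label, output name, and workspace identifier are placeholders.

```terraform
data "anthropic_beta_claude_tag_slack_channels" "instruction_origin" {
  slack_workspace_id = "T0123ABCD" # placeholder
  include_inherited  = true
}

# Maps each Slack channel to its contributing level names, broadest first.
# The inner list is empty when no level contributes text.
# Assumption: each element has exactly one non-null member.
output "instruction_levels" {
  value = {
    for ch in data.anthropic_beta_claude_tag_slack_channels.instruction_origin.items :
    ch.slack.channel_id => [
      for src in ch.sources.instructions :
      one([for level, v in src : level if v != null])
    ]
  }
}
```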

<a id="nestedatt--items--sources--instructions--default"></a>
### Nested Schema for `items.sources.instructions.default`


<a id="nestedatt--items--sources--instructions--slack_channel"></a>
### Nested Schema for `items.sources.instructions.slack_channel`

Read-Only:

- `slack_channel_id` (String) The channel's identifier, starting with `slch_`.


<a id="nestedatt--items--sources--instructions--slack_default"></a>
### Nested Schema for `items.sources.instructions.slack_default`


<a id="nestedatt--items--sources--instructions--slack_grid_channel"></a>
### Nested Schema for `items.sources.instructions.slack_grid_channel`

Read-Only:

- `slack` (Attributes) Slack's own identifiers for the channel under that other workspace. (see [below for nested schema](#nestedatt--items--sources--instructions--slack_grid_channel--slack))

<a id="nestedatt--items--sources--instructions--slack_grid_channel--slack"></a>
### Nested Schema for `items.sources.instructions.slack_grid_channel.slack`

Read-Only:

- `channel_id` (String) Slack's identifier for the channel, starting with `C` or `G`, such as `C0456EFGH`.
- `workspace_id` (String) Slack's identifier for the workspace the channel is in, starting with `T`, such as `T0123ABCD`.



<a id="nestedatt--items--sources--instructions--slack_parent_channel"></a>
### Nested Schema for `items.sources.instructions.slack_parent_channel`

Read-Only:

- `slack_channel_id` (String) The parent channel's identifier, starting with `slch_`.


<a id="nestedatt--items--sources--instructions--slack_workspace"></a>
### Nested Schema for `items.sources.instructions.slack_workspace`

Read-Only:

- `slack_workspace_id` (String) The workspace's identifier, starting with `slws_`.



<a id="nestedatt--items--sources--model"></a>
### Nested Schema for `items.sources.model`

Read-Only:

- `default` (Attributes) (see [below for nested schema](#nestedatt--items--sources--model--default))
- `slack_channel` (Attributes) (see [below for nested schema](#nestedatt--items--sources--model--slack_channel))
- `slack_default` (Attributes) (see [below for nested schema](#nestedatt--items--sources--model--slack_default))
- `slack_grid_channel` (Attributes) (see [below for nested schema](#nestedatt--items--sources--model--slack_grid_channel))
- `slack_parent_channel` (Attributes) (see [below for nested schema](#nestedatt--items--sources--model--slack_parent_channel))
- `slack_workspace` (Attributes) (see [below for nested schema](#nestedatt--items--sources--model--slack_workspace))

<a id="nestedatt--items--sources--model--default"></a>
### Nested Schema for `items.sources.model.default`


<a id="nestedatt--items--sources--model--slack_channel"></a>
### Nested Schema for `items.sources.model.slack_channel`

Read-Only:

- `slack_channel_id` (String) The channel's identifier, starting with `slch_`.


<a id="nestedatt--items--sources--model--slack_default"></a>
### Nested Schema for `items.sources.model.slack_default`


<a id="nestedatt--items--sources--model--slack_grid_channel"></a>
### Nested Schema for `items.sources.model.slack_grid_channel`

Read-Only:

- `slack` (Attributes) Slack's own identifiers for the channel under that other workspace. (see [below for nested schema](#nestedatt--items--sources--model--slack_grid_channel--slack))

<a id="nestedatt--items--sources--model--slack_grid_channel--slack"></a>
### Nested Schema for `items.sources.model.slack_grid_channel.slack`

Read-Only:

- `channel_id` (String) Slack's identifier for the channel, starting with `C` or `G`, such as `C0456EFGH`.
- `workspace_id` (String) Slack's identifier for the workspace the channel is in, starting with `T`, such as `T0123ABCD`.



<a id="nestedatt--items--sources--model--slack_parent_channel"></a>
### Nested Schema for `items.sources.model.slack_parent_channel`

Read-Only:

- `slack_channel_id` (String) The parent channel's identifier, starting with `slch_`.


<a id="nestedatt--items--sources--model--slack_workspace"></a>
### Nested Schema for `items.sources.model.slack_workspace`

Read-Only:

- `slack_workspace_id` (String) The workspace's identifier, starting with `slws_`.



<a id="nestedatt--items--sources--reply_mode"></a>
### Nested Schema for `items.sources.reply_mode`

Read-Only:

- `default` (Attributes) (see [below for nested schema](#nestedatt--items--sources--reply_mode--default))
- `slack_channel` (Attributes) (see [below for nested schema](#nestedatt--items--sources--reply_mode--slack_channel))
- `slack_default` (Attributes) (see [below for nested schema](#nestedatt--items--sources--reply_mode--slack_default))
- `slack_grid_channel` (Attributes) (see [below for nested schema](#nestedatt--items--sources--reply_mode--slack_grid_channel))
- `slack_parent_channel` (Attributes) (see [below for nested schema](#nestedatt--items--sources--reply_mode--slack_parent_channel))
- `slack_workspace` (Attributes) (see [below for nested schema](#nestedatt--items--sources--reply_mode--slack_workspace))

<a id="nestedatt--items--sources--reply_mode--default"></a>
### Nested Schema for `items.sources.reply_mode.default`


<a id="nestedatt--items--sources--reply_mode--slack_channel"></a>
### Nested Schema for `items.sources.reply_mode.slack_channel`

Read-Only:

- `slack_channel_id` (String) The channel's identifier, starting with `slch_`.


<a id="nestedatt--items--sources--reply_mode--slack_default"></a>
### Nested Schema for `items.sources.reply_mode.slack_default`


<a id="nestedatt--items--sources--reply_mode--slack_grid_channel"></a>
### Nested Schema for `items.sources.reply_mode.slack_grid_channel`

Read-Only:

- `slack` (Attributes) Slack's own identifiers for the channel under that other workspace. (see [below for nested schema](#nestedatt--items--sources--reply_mode--slack_grid_channel--slack))

<a id="nestedatt--items--sources--reply_mode--slack_grid_channel--slack"></a>
### Nested Schema for `items.sources.reply_mode.slack_grid_channel.slack`

Read-Only:

- `channel_id` (String) Slack's identifier for the channel, starting with `C` or `G`, such as `C0456EFGH`.
- `workspace_id` (String) Slack's identifier for the workspace the channel is in, starting with `T`, such as `T0123ABCD`.



<a id="nestedatt--items--sources--reply_mode--slack_parent_channel"></a>
### Nested Schema for `items.sources.reply_mode.slack_parent_channel`

Read-Only:

- `slack_channel_id` (String) The parent channel's identifier, starting with `slch_`.


<a id="nestedatt--items--sources--reply_mode--slack_workspace"></a>
### Nested Schema for `items.sources.reply_mode.slack_workspace`

Read-Only:

- `slack_workspace_id` (String) The workspace's identifier, starting with `slws_`.
