---
# generated by https://github.com/hashicorp/terraform-plugin-docs
page_title: "anthropic_beta_claude_tag_slack_workspace Data Source - Anthropic"
subcategory: ""
description: |-
  A Slack workspace the organization has connected, either directly or through its Slack Enterprise Grid. Returns the settings the workspace stores or, with include_inherited, the settings that apply in it.
---

# anthropic_beta_claude_tag_slack_workspace (Data Source)

A Slack workspace the organization has connected, either directly or through its Slack Enterprise Grid. Returns the settings the workspace stores or, with `include_inherited`, the settings that apply in it.
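
## Example Usage

A minimal sketch of reading one workspace by its `id`, assuming the provider is already configured. The variable `workspace_id`, the label `example`, and the output name are hypothetical.

```terraform
# Hypothetical input: the workspace's identifier, starting with `slws_`.
variable "workspace_id" {
  type = string
}

# `include_inherited` is left out, so `settings` holds what the workspace stores.
data "anthropic_beta_claude_tag_slack_workspace" "example" {
  id = var.workspace_id
}

# Hypothetical output exposing the stored settings object.
output "stored_settings" {
  value = data.anthropic_beta_claude_tag_slack_workspace.example.settings
}
```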



<!-- schema generated by tfplugindocs -->
## Schema

### Optional

- `betas` (List of String) Values to send in the `anthropic-beta` header, in addition to `experimental-claude-tag-2026-10-21` (always sent) and the provider's `betas`.
- `find_one_by` (Attributes) Criteria for looking the workspace up by Slack's own identifier. (see [below for nested schema](#nestedatt--find_one_by))
- `id` (String) The workspace's identifier, starting with `slws_`.
- `include_inherited` (Boolean) When `true`, `settings` holds the values that apply in the workspace after the organization's Slack defaults are taken into account, and every member of `sources` names the settings level its value comes from. When `false` or omitted, `settings` holds what the workspace itself stores.
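
One way to see the effect of `include_inherited` is to read the same workspace twice and compare the results. This sketch assumes that a setting the workspace does not store reads as `null`. The variables, labels, and output name are hypothetical.

```terraform
# Hypothetical input: the workspace's identifier, starting with `slws_`.
variable "workspace_id" {
  type = string
}

# Hypothetical input: extra `anthropic-beta` values. Null leaves `betas` unset.
variable "extra_betas" {
  type    = list(string)
  default = null
}

# What the workspace itself stores.
data "anthropic_beta_claude_tag_slack_workspace" "stored" {
  id    = var.workspace_id
  betas = var.extra_betas
}

# What applies once the organization's Slack defaults are taken into account.
data "anthropic_beta_claude_tag_slack_workspace" "effective" {
  id                = var.workspace_id
  betas             = var.extra_betas
  include_inherited = true
}

# Assumption: an unstored setting is null. True when the workspace stores no
# model but one still applies in it.
output "model_is_inherited" {
  value = (
    data.anthropic_beta_claude_tag_slack_workspace.stored.settings.model == null &&
    data.anthropic_beta_claude_tag_slack_workspace.effective.settings.model != null
  )
}
```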

### Read-Only

- `created_at` (String) Time the workspace was set up, regardless of how it was set up. It stays the same for as long as `id` does.
- `settings` (Attributes) What the workspace itself stores or, with `include_inherited`, what applies in it. `sources` shows the settings level each value comes from. (see [below for nested schema](#nestedatt--settings))
- `slack` (Attributes) Slack's own identifier for the workspace. (see [below for nested schema](#nestedatt--slack))
- `sources` (Attributes) For each setting, the settings level its value in `settings` comes from. (see [below for nested schema](#nestedatt--sources))
- `updated_at` (String) Time Claude Tag's record of the workspace last changed. It moves on every change to a setting, and can also move when something that no response exposes changes. A later value therefore means the workspace should be read again, not necessarily that a setting changed. Attaching or detaching a Bundle does not by itself move it.
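
Because `updated_at` can move without any setting changing, a configuration that should react only to setting changes might key on the content of `settings` instead. This is a sketch assuming Terraform 1.4 or later, which provides the built-in `terraform_data` resource. The variable and labels are hypothetical.

```terraform
# Hypothetical input: the workspace's identifier, starting with `slws_`.
variable "workspace_id" {
  type = string
}

data "anthropic_beta_claude_tag_slack_workspace" "watched" {
  id                = var.workspace_id
  include_inherited = true
}

# Assumption: Terraform 1.4+. Replaced only when the hash of `settings`
# changes, not whenever `updated_at` moves.
resource "terraform_data" "settings_watch" {
  triggers_replace = sha256(jsonencode(
    data.anthropic_beta_claude_tag_slack_workspace.watched.settings
  ))
}
```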

<a id="nestedatt--find_one_by"></a>
### Nested Schema for `find_one_by`

Optional:

- `slack_workspace_id` (String) Slack's identifier for one workspace, as in the workspace object's `slack.workspace_id`, not its `id`. With it `data` holds that workspace alone, or nothing when it is not set up.
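
A minimal sketch of resolving a Slack identifier to the `slws_` identifier, assuming `find_one_by` is used in place of `id` and the workspace is set up. `T0123ABCD` is a placeholder, and the label and output name are hypothetical.

```terraform
# Assumption: `find_one_by` is set in place of `id`.
data "anthropic_beta_claude_tag_slack_workspace" "by_slack_id" {
  find_one_by = {
    # Placeholder: Slack's own identifier, starting with `T`.
    slack_workspace_id = "T0123ABCD"
  }
}

# Hypothetical output: the matching workspace's `slws_` identifier.
output "workspace_id" {
  value = data.anthropic_beta_claude_tag_slack_workspace.by_slack_id.id
}
```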


<a id="nestedatt--settings"></a>
### Nested Schema for `settings`

Read-Only:

- `enabled` (Boolean) Whether Claude is on. The nearest settings level that sets it determines the value.
- `environment_id` (String) The environment Claude's sessions run in: either an environment identifier, starting with `env_`, or the identifier of a self-hosted runner pool, starting with `ccpool_`. The nearest settings level that sets it determines the value.
- `guest_policy` (Attributes) What Claude does in a channel while a Slack guest is in it. The nearest settings level that sets it determines the value. (see [below for nested schema](#nestedatt--settings--guest_policy))
- `instructions` (String) Instructions for Claude. Instructions accumulate: the text from every settings level that sets them is joined, broadest level first.
- `model` (String) The model Claude uses: a model identifier or the name of a model line. The nearest settings level that sets it determines the value. When no level sets it, Claude uses the product's default model.
- `reply_mode` (Attributes) How Claude takes part in a channel. Only a channel stores a reply mode, and no settings level passes one on, so it is always null on a workspace. Null on a channel means the channel does not store one yet: Claude then follows the reply mode chosen in Slack, or `automatic` if none was chosen. A stored reply mode can be changed but never cleared. (see [below for nested schema](#nestedatt--settings--reply_mode))
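
These attributes can be checked and summarized in configuration. The sketch below assumes Terraform 1.3 or later (for `startswith`). The variable, label, locals, output, and summary strings are hypothetical.

```terraform
# Hypothetical input: the workspace's identifier, starting with `slws_`.
variable "workspace_id" {
  type = string
}

data "anthropic_beta_claude_tag_slack_workspace" "checked" {
  id                = var.workspace_id
  include_inherited = true

  lifecycle {
    # Fail the run unless Claude is on in this workspace.
    postcondition {
      condition     = self.settings.enabled == true
      error_message = "Claude is not enabled in this Slack workspace."
    }
  }
}

locals {
  settings = data.anthropic_beta_claude_tag_slack_workspace.checked.settings

  # Guard `startswith` against a null value, then classify it by prefix.
  environment_kind = (
    local.settings.environment_id == null ? "none" :
    startswith(local.settings.environment_id, "ccpool_") ? "self-hosted runner pool" :
    "environment"
  )
}

output "settings_summary" {
  value = {
    environment_kind = local.environment_kind
    model            = local.settings.model
  }
}
```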

<a id="nestedatt--settings--guest_policy"></a>
### Nested Schema for `settings.guest_policy`

Read-Only:

- `allow` (Attributes) (see [below for nested schema](#nestedatt--settings--guest_policy--allow))
- `channel_only` (Attributes) (see [below for nested schema](#nestedatt--settings--guest_policy--channel_only))
- `restrict` (Attributes) (see [below for nested schema](#nestedatt--settings--guest_policy--restrict))
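
These three members have no attributes of their own, so the policy appears to be signaled by which member is present. A sketch of extracting its name, assuming at most one member is non-null at a time. The variable, label, local, and output name are hypothetical.

```terraform
# Hypothetical input: the workspace's identifier, starting with `slws_`.
variable "workspace_id" {
  type = string
}

data "anthropic_beta_claude_tag_slack_workspace" "guests" {
  id                = var.workspace_id
  include_inherited = true
}

locals {
  guest_policy = data.anthropic_beta_claude_tag_slack_workspace.guests.settings.guest_policy
}

# Assumption: at most one member is non-null. `one` returns null for an empty
# list and raises an error if more than one name remains.
output "guest_policy_name" {
  value = local.guest_policy == null ? null : one([
    for name, member in local.guest_policy : name if member != null
  ])
}
```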

<a id="nestedatt--settings--guest_policy--allow"></a>
### Nested Schema for `settings.guest_policy.allow`


<a id="nestedatt--settings--guest_policy--channel_only"></a>
### Nested Schema for `settings.guest_policy.channel_only`


<a id="nestedatt--settings--guest_policy--restrict"></a>
### Nested Schema for `settings.guest_policy.restrict`



<a id="nestedatt--settings--reply_mode"></a>
### Nested Schema for `settings.reply_mode`

Read-Only:

- `always_awake` (Attributes) (see [below for nested schema](#nestedatt--settings--reply_mode--always_awake))
- `automatic` (Attributes) (see [below for nested schema](#nestedatt--settings--reply_mode--automatic))
- `mention_only` (Attributes) (see [below for nested schema](#nestedatt--settings--reply_mode--mention_only))
- `thread` (Attributes) (see [below for nested schema](#nestedatt--settings--reply_mode--thread))

<a id="nestedatt--settings--reply_mode--always_awake"></a>
### Nested Schema for `settings.reply_mode.always_awake`


<a id="nestedatt--settings--reply_mode--automatic"></a>
### Nested Schema for `settings.reply_mode.automatic`


<a id="nestedatt--settings--reply_mode--mention_only"></a>
### Nested Schema for `settings.reply_mode.mention_only`


<a id="nestedatt--settings--reply_mode--thread"></a>
### Nested Schema for `settings.reply_mode.thread`




<a id="nestedatt--slack"></a>
### Nested Schema for `slack`

Read-Only:

- `workspace_id` (String) Slack's identifier for the workspace, starting with `T`, such as `T0123ABCD`.
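
Slack's identifier differs from the workspace's `id`, so a mapping between the two can be useful when several workspaces are connected. A minimal sketch follows; the variable, label, and output name are hypothetical.

```terraform
# Hypothetical input: workspace identifiers, each starting with `slws_`.
variable "workspace_ids" {
  type = set(string)
}

# Read each workspace by its `id`.
data "anthropic_beta_claude_tag_slack_workspace" "all" {
  for_each = var.workspace_ids
  id       = each.value
}

# Map Slack's `T...` identifier to the matching `slws_` identifier.
output "id_by_slack_workspace_id" {
  value = {
    for ws in data.anthropic_beta_claude_tag_slack_workspace.all :
    ws.slack.workspace_id => ws.id
  }
}
```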


<a id="nestedatt--sources"></a>
### Nested Schema for `sources`

Read-Only:

- `enabled` (Attributes) The settings level `enabled` comes from. (see [below for nested schema](#nestedatt--sources--enabled))
- `environment_id` (Attributes) The settings level `environment_id` comes from. (see [below for nested schema](#nestedatt--sources--environment_id))
- `guest_policy` (Attributes) The settings level `guest_policy` comes from. (see [below for nested schema](#nestedatt--sources--guest_policy))
- `instructions` (Attributes List) Every settings level that contributes text to `instructions`, broadest first, in the order their text is joined. Empty when none does. (see [below for nested schema](#nestedatt--sources--instructions))
- `model` (Attributes) The settings level `model` comes from. (see [below for nested schema](#nestedatt--sources--model))
- `reply_mode` (Attributes) The settings level `reply_mode` comes from: the channel, when it stores one. With `include_inherited = true` and no stored mode, it is `default`. (see [below for nested schema](#nestedatt--sources--reply_mode))
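
Each single-valued source can be reduced to the name of its level. This sketch assumes that, with `include_inherited = true`, exactly one member of each source object (such as `default` or `slack_workspace`) is non-null. The variable, label, local, and output name are hypothetical.

```terraform
# Hypothetical input: the workspace's identifier, starting with `slws_`.
variable "workspace_id" {
  type = string
}

data "anthropic_beta_claude_tag_slack_workspace" "traced" {
  id                = var.workspace_id
  include_inherited = true
}

locals {
  sources = data.anthropic_beta_claude_tag_slack_workspace.traced.sources
}

# Assumption: one non-null member per source names the level.
# `instructions` is left out because it is a list of levels.
output "level_by_setting" {
  value = {
    for setting in ["enabled", "environment_id", "guest_policy", "model", "reply_mode"] :
    setting => one([
      for level, detail in local.sources[setting] : level if detail != null
    ])
  }
}
```

Since a workspace never stores a reply mode, the `reply_mode` entry should name `default` here.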

<a id="nestedatt--sources--enabled"></a>
### Nested Schema for `sources.enabled`

Read-Only:

- `default` (Attributes) (see [below for nested schema](#nestedatt--sources--enabled--default))
- `slack_channel` (Attributes) (see [below for nested schema](#nestedatt--sources--enabled--slack_channel))
- `slack_default` (Attributes) (see [below for nested schema](#nestedatt--sources--enabled--slack_default))
- `slack_grid_channel` (Attributes) (see [below for nested schema](#nestedatt--sources--enabled--slack_grid_channel))
- `slack_parent_channel` (Attributes) (see [below for nested schema](#nestedatt--sources--enabled--slack_parent_channel))
- `slack_workspace` (Attributes) (see [below for nested schema](#nestedatt--sources--enabled--slack_workspace))

<a id="nestedatt--sources--enabled--default"></a>
### Nested Schema for `sources.enabled.default`


<a id="nestedatt--sources--enabled--slack_channel"></a>
### Nested Schema for `sources.enabled.slack_channel`

Read-Only:

- `slack_channel_id` (String) The channel's identifier, starting with `slch_`.


<a id="nestedatt--sources--enabled--slack_default"></a>
### Nested Schema for `sources.enabled.slack_default`


<a id="nestedatt--sources--enabled--slack_grid_channel"></a>
### Nested Schema for `sources.enabled.slack_grid_channel`

Read-Only:

- `slack` (Attributes) Slack's own identifiers for the channel and for the workspace it is in, which is a workspace other than this one. (see [below for nested schema](#nestedatt--sources--enabled--slack_grid_channel--slack))

<a id="nestedatt--sources--enabled--slack_grid_channel--slack"></a>
### Nested Schema for `sources.enabled.slack_grid_channel.slack`

Read-Only:

- `channel_id` (String) Slack's identifier for the channel, starting with `C` or `G`, such as `C0456EFGH`.
- `workspace_id` (String) Slack's identifier for the workspace the channel is in, starting with `T`, such as `T0123ABCD`.



<a id="nestedatt--sources--enabled--slack_parent_channel"></a>
### Nested Schema for `sources.enabled.slack_parent_channel`

Read-Only:

- `slack_channel_id` (String) The parent channel's identifier, starting with `slch_`.


<a id="nestedatt--sources--enabled--slack_workspace"></a>
### Nested Schema for `sources.enabled.slack_workspace`

Read-Only:

- `slack_workspace_id` (String) The workspace's identifier, starting with `slws_`.



<a id="nestedatt--sources--environment_id"></a>
### Nested Schema for `sources.environment_id`

Read-Only:

- `default` (Attributes) (see [below for nested schema](#nestedatt--sources--environment_id--default))
- `slack_channel` (Attributes) (see [below for nested schema](#nestedatt--sources--environment_id--slack_channel))
- `slack_default` (Attributes) (see [below for nested schema](#nestedatt--sources--environment_id--slack_default))
- `slack_grid_channel` (Attributes) (see [below for nested schema](#nestedatt--sources--environment_id--slack_grid_channel))
- `slack_parent_channel` (Attributes) (see [below for nested schema](#nestedatt--sources--environment_id--slack_parent_channel))
- `slack_workspace` (Attributes) (see [below for nested schema](#nestedatt--sources--environment_id--slack_workspace))

<a id="nestedatt--sources--environment_id--default"></a>
### Nested Schema for `sources.environment_id.default`


<a id="nestedatt--sources--environment_id--slack_channel"></a>
### Nested Schema for `sources.environment_id.slack_channel`

Read-Only:

- `slack_channel_id` (String) The channel's identifier, starting with `slch_`.


<a id="nestedatt--sources--environment_id--slack_default"></a>
### Nested Schema for `sources.environment_id.slack_default`


<a id="nestedatt--sources--environment_id--slack_grid_channel"></a>
### Nested Schema for `sources.environment_id.slack_grid_channel`

Read-Only:

- `slack` (Attributes) Slack's own identifiers for the channel and for the workspace it is in, which is a workspace other than this one. (see [below for nested schema](#nestedatt--sources--environment_id--slack_grid_channel--slack))

<a id="nestedatt--sources--environment_id--slack_grid_channel--slack"></a>
### Nested Schema for `sources.environment_id.slack_grid_channel.slack`

Read-Only:

- `channel_id` (String) Slack's identifier for the channel, starting with `C` or `G`, such as `C0456EFGH`.
- `workspace_id` (String) Slack's identifier for the workspace the channel is in, starting with `T`, such as `T0123ABCD`.



<a id="nestedatt--sources--environment_id--slack_parent_channel"></a>
### Nested Schema for `sources.environment_id.slack_parent_channel`

Read-Only:

- `slack_channel_id` (String) The parent channel's identifier, starting with `slch_`.


<a id="nestedatt--sources--environment_id--slack_workspace"></a>
### Nested Schema for `sources.environment_id.slack_workspace`

Read-Only:

- `slack_workspace_id` (String) The workspace's identifier, starting with `slws_`.



<a id="nestedatt--sources--guest_policy"></a>
### Nested Schema for `sources.guest_policy`

Read-Only:

- `default` (Attributes) (see [below for nested schema](#nestedatt--sources--guest_policy--default))
- `slack_channel` (Attributes) (see [below for nested schema](#nestedatt--sources--guest_policy--slack_channel))
- `slack_default` (Attributes) (see [below for nested schema](#nestedatt--sources--guest_policy--slack_default))
- `slack_grid_channel` (Attributes) (see [below for nested schema](#nestedatt--sources--guest_policy--slack_grid_channel))
- `slack_parent_channel` (Attributes) (see [below for nested schema](#nestedatt--sources--guest_policy--slack_parent_channel))
- `slack_workspace` (Attributes) (see [below for nested schema](#nestedatt--sources--guest_policy--slack_workspace))

<a id="nestedatt--sources--guest_policy--default"></a>
### Nested Schema for `sources.guest_policy.default`


<a id="nestedatt--sources--guest_policy--slack_channel"></a>
### Nested Schema for `sources.guest_policy.slack_channel`

Read-Only:

- `slack_channel_id` (String) The channel's identifier, starting with `slch_`.


<a id="nestedatt--sources--guest_policy--slack_default"></a>
### Nested Schema for `sources.guest_policy.slack_default`


<a id="nestedatt--sources--guest_policy--slack_grid_channel"></a>
### Nested Schema for `sources.guest_policy.slack_grid_channel`

Read-Only:

- `slack` (Attributes) Slack's own identifiers for the channel and for the workspace it is in, which is a workspace other than this one. (see [below for nested schema](#nestedatt--sources--guest_policy--slack_grid_channel--slack))

<a id="nestedatt--sources--guest_policy--slack_grid_channel--slack"></a>
### Nested Schema for `sources.guest_policy.slack_grid_channel.slack`

Read-Only:

- `channel_id` (String) Slack's identifier for the channel, starting with `C` or `G`, such as `C0456EFGH`.
- `workspace_id` (String) Slack's identifier for the workspace the channel is in, starting with `T`, such as `T0123ABCD`.



<a id="nestedatt--sources--guest_policy--slack_parent_channel"></a>
### Nested Schema for `sources.guest_policy.slack_parent_channel`

Read-Only:

- `slack_channel_id` (String) The parent channel's identifier, starting with `slch_`.


<a id="nestedatt--sources--guest_policy--slack_workspace"></a>
### Nested Schema for `sources.guest_policy.slack_workspace`

Read-Only:

- `slack_workspace_id` (String) The workspace's identifier, starting with `slws_`.



<a id="nestedatt--sources--instructions"></a>
### Nested Schema for `sources.instructions`

Read-Only:

- `default` (Attributes) (see [below for nested schema](#nestedatt--sources--instructions--default))
- `slack_channel` (Attributes) (see [below for nested schema](#nestedatt--sources--instructions--slack_channel))
- `slack_default` (Attributes) (see [below for nested schema](#nestedatt--sources--instructions--slack_default))
- `slack_grid_channel` (Attributes) (see [below for nested schema](#nestedatt--sources--instructions--slack_grid_channel))
- `slack_parent_channel` (Attributes) (see [below for nested schema](#nestedatt--sources--instructions--slack_parent_channel))
- `slack_workspace` (Attributes) (see [below for nested schema](#nestedatt--sources--instructions--slack_workspace))
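
Because `sources.instructions` is a list, the contributing levels can be listed in the order their text is joined. A sketch assuming each entry has exactly one non-null member; the variable, label, and output name are hypothetical.

```terraform
# Hypothetical input: the workspace's identifier, starting with `slws_`.
variable "workspace_id" {
  type = string
}

data "anthropic_beta_claude_tag_slack_workspace" "instructed" {
  id                = var.workspace_id
  include_inherited = true
}

# Assumption: one non-null member per entry names the level. List order is
# preserved, so the broadest level comes first.
output "instruction_levels" {
  value = [
    for entry in data.anthropic_beta_claude_tag_slack_workspace.instructed.sources.instructions :
    one([for level, detail in entry : level if detail != null])
  ]
}
```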

<a id="nestedatt--sources--instructions--default"></a>
### Nested Schema for `sources.instructions.default`


<a id="nestedatt--sources--instructions--slack_channel"></a>
### Nested Schema for `sources.instructions.slack_channel`

Read-Only:

- `slack_channel_id` (String) The channel's identifier, starting with `slch_`.


<a id="nestedatt--sources--instructions--slack_default"></a>
### Nested Schema for `sources.instructions.slack_default`


<a id="nestedatt--sources--instructions--slack_grid_channel"></a>
### Nested Schema for `sources.instructions.slack_grid_channel`

Read-Only:

- `slack` (Attributes) Slack's own identifiers for the channel and for the workspace it is in, which is a workspace other than this one. (see [below for nested schema](#nestedatt--sources--instructions--slack_grid_channel--slack))

<a id="nestedatt--sources--instructions--slack_grid_channel--slack"></a>
### Nested Schema for `sources.instructions.slack_grid_channel.slack`

Read-Only:

- `channel_id` (String) Slack's identifier for the channel, starting with `C` or `G`, such as `C0456EFGH`.
- `workspace_id` (String) Slack's identifier for the workspace the channel is in, starting with `T`, such as `T0123ABCD`.



<a id="nestedatt--sources--instructions--slack_parent_channel"></a>
### Nested Schema for `sources.instructions.slack_parent_channel`

Read-Only:

- `slack_channel_id` (String) The parent channel's identifier, starting with `slch_`.


<a id="nestedatt--sources--instructions--slack_workspace"></a>
### Nested Schema for `sources.instructions.slack_workspace`

Read-Only:

- `slack_workspace_id` (String) The workspace's identifier, starting with `slws_`.



<a id="nestedatt--sources--model"></a>
### Nested Schema for `sources.model`

Read-Only:

- `default` (Attributes) (see [below for nested schema](#nestedatt--sources--model--default))
- `slack_channel` (Attributes) (see [below for nested schema](#nestedatt--sources--model--slack_channel))
- `slack_default` (Attributes) (see [below for nested schema](#nestedatt--sources--model--slack_default))
- `slack_grid_channel` (Attributes) (see [below for nested schema](#nestedatt--sources--model--slack_grid_channel))
- `slack_parent_channel` (Attributes) (see [below for nested schema](#nestedatt--sources--model--slack_parent_channel))
- `slack_workspace` (Attributes) (see [below for nested schema](#nestedatt--sources--model--slack_workspace))

<a id="nestedatt--sources--model--default"></a>
### Nested Schema for `sources.model.default`


<a id="nestedatt--sources--model--slack_channel"></a>
### Nested Schema for `sources.model.slack_channel`

Read-Only:

- `slack_channel_id` (String) The channel's identifier, starting with `slch_`.


<a id="nestedatt--sources--model--slack_default"></a>
### Nested Schema for `sources.model.slack_default`


<a id="nestedatt--sources--model--slack_grid_channel"></a>
### Nested Schema for `sources.model.slack_grid_channel`

Read-Only:

- `slack` (Attributes) Slack's own identifiers for the channel and for the workspace it is in, which is a workspace other than this one. (see [below for nested schema](#nestedatt--sources--model--slack_grid_channel--slack))

<a id="nestedatt--sources--model--slack_grid_channel--slack"></a>
### Nested Schema for `sources.model.slack_grid_channel.slack`

Read-Only:

- `channel_id` (String) Slack's identifier for the channel, starting with `C` or `G`, such as `C0456EFGH`.
- `workspace_id` (String) Slack's identifier for the workspace the channel is in, starting with `T`, such as `T0123ABCD`.



<a id="nestedatt--sources--model--slack_parent_channel"></a>
### Nested Schema for `sources.model.slack_parent_channel`

Read-Only:

- `slack_channel_id` (String) The parent channel's identifier, starting with `slch_`.


<a id="nestedatt--sources--model--slack_workspace"></a>
### Nested Schema for `sources.model.slack_workspace`

Read-Only:

- `slack_workspace_id` (String) The workspace's identifier, starting with `slws_`.



<a id="nestedatt--sources--reply_mode"></a>
### Nested Schema for `sources.reply_mode`

Read-Only:

- `default` (Attributes) (see [below for nested schema](#nestedatt--sources--reply_mode--default))
- `slack_channel` (Attributes) (see [below for nested schema](#nestedatt--sources--reply_mode--slack_channel))
- `slack_default` (Attributes) (see [below for nested schema](#nestedatt--sources--reply_mode--slack_default))
- `slack_grid_channel` (Attributes) (see [below for nested schema](#nestedatt--sources--reply_mode--slack_grid_channel))
- `slack_parent_channel` (Attributes) (see [below for nested schema](#nestedatt--sources--reply_mode--slack_parent_channel))
- `slack_workspace` (Attributes) (see [below for nested schema](#nestedatt--sources--reply_mode--slack_workspace))

<a id="nestedatt--sources--reply_mode--default"></a>
### Nested Schema for `sources.reply_mode.default`


<a id="nestedatt--sources--reply_mode--slack_channel"></a>
### Nested Schema for `sources.reply_mode.slack_channel`

Read-Only:

- `slack_channel_id` (String) The channel's identifier, starting with `slch_`.


<a id="nestedatt--sources--reply_mode--slack_default"></a>
### Nested Schema for `sources.reply_mode.slack_default`


<a id="nestedatt--sources--reply_mode--slack_grid_channel"></a>
### Nested Schema for `sources.reply_mode.slack_grid_channel`

Read-Only:

- `slack` (Attributes) Slack's own identifiers for the channel and for the workspace it is in, which is a workspace other than this one. (see [below for nested schema](#nestedatt--sources--reply_mode--slack_grid_channel--slack))

<a id="nestedatt--sources--reply_mode--slack_grid_channel--slack"></a>
### Nested Schema for `sources.reply_mode.slack_grid_channel.slack`

Read-Only:

- `channel_id` (String) Slack's identifier for the channel, starting with `C` or `G`, such as `C0456EFGH`.
- `workspace_id` (String) Slack's identifier for the workspace the channel is in, starting with `T`, such as `T0123ABCD`.



<a id="nestedatt--sources--reply_mode--slack_parent_channel"></a>
### Nested Schema for `sources.reply_mode.slack_parent_channel`

Read-Only:

- `slack_channel_id` (String) The parent channel's identifier, starting with `slch_`.


<a id="nestedatt--sources--reply_mode--slack_workspace"></a>
### Nested Schema for `sources.reply_mode.slack_workspace`

Read-Only:

- `slack_workspace_id` (String) The workspace's identifier, starting with `slws_`.
