---
# generated by https://github.com/hashicorp/terraform-plugin-docs
page_title: "anthropic_beta_claude_tag_slack_workspaces Data Source - Anthropic"
subcategory: ""
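description: |-
  Lists the Slack workspaces set up for Claude Tag, with their settings and the settings level each value comes from.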
---

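# anthropic_beta_claude_tag_slack_workspaces (Data Source)

Lists the Slack workspaces set up for Claude Tag, with their settings and the settings level each value comes from.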





<!-- schema generated by tfplugindocs -->
## Schema

### Optional

- `betas` (List of String) Values to send in the `anthropic-beta` header, in addition to `experimental-claude-tag-2026-10-21` (always sent) and the provider's `betas`.
- `include_inherited` (Boolean) When `true`, `settings` holds the values that apply in each workspace once the organization's Slack defaults are taken into account, and every member of `sources` names the settings level its value comes from. When `false` or unset, `settings` holds only what each workspace itself stores.
- `max_items` (Number) Maximum number of items to fetch. If unset or 0, all items are fetched.
- `slack_workspace_id` (String) Slack's identifier for one workspace, as in the workspace object's `slack.workspace_id`, not its `id`. With it `data` holds that workspace alone, or nothing when it is not set up.
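
As a minimal sketch of how these arguments combine, the configuration below looks up a single workspace by its Slack identifier and requests inherited settings. It assumes the Anthropic provider is already configured; the `by_slack_id` and `workspace_id` labels are hypothetical, and `T0123ABCD` is a placeholder.

```terraform
# Assumes the Anthropic provider is already configured.
data "anthropic_beta_claude_tag_slack_workspaces" "by_slack_id" {
  # Placeholder Slack identifier (starts with `T`), not the `slws_` id.
  slack_workspace_id = "T0123ABCD"

  # Return the values that apply once the organization's Slack defaults are included.
  include_inherited = true
}

# Hypothetical output name.
output "workspace_id" {
  # `one` returns the single id, or null when `items` is empty.
  value = one(data.anthropic_beta_claude_tag_slack_workspaces.by_slack_id.items[*].id)
}
```

Using `one` rather than `items[0]` avoids an index error when the workspace is not set up.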

### Read-Only

- `items` (Attributes List) The workspaces returned by the data source. (see [below for nested schema](#nestedatt--items))
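
A minimal sketch of reading `items` without a workspace filter, assuming the Anthropic provider is already configured. The `first_fifty` and `workspace_ids` labels and the limit of 50 are hypothetical choices for illustration.

```terraform
# Assumes the Anthropic provider is already configured.
data "anthropic_beta_claude_tag_slack_workspaces" "first_fifty" {
  # Illustrative limit; leave unset or use 0 to fetch every workspace.
  max_items = 50
}

# Hypothetical output name.
output "workspace_ids" {
  # Collects the `slws_` identifier of each returned workspace.
  value = data.anthropic_beta_claude_tag_slack_workspaces.first_fifty.items[*].id
}
```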

<a id="nestedatt--items"></a>
### Nested Schema for `items`

Read-Only:

- `created_at` (String) Time the workspace was set up, regardless of how it was set up. It stays the same for as long as `id` does.
- `id` (String) The workspace's identifier, starting with `slws_`. It does not change while the workspace stays set up. A workspace that is removed and set up again gets a new identifier, and requests for the old one keep returning 404; look the workspace up by its Slack identifier to find the new one.
- `settings` (Attributes) What the workspace itself stores or, with `include_inherited = true`, what applies in it. `sources` shows where each value comes from. (see [below for nested schema](#nestedatt--items--settings))
- `slack` (Attributes) Slack's own identifier for the workspace. (see [below for nested schema](#nestedatt--items--slack))
- `sources` (Attributes) For each setting, the settings level its value in `settings` comes from. (see [below for nested schema](#nestedatt--items--sources))
- `updated_at` (String) Time Claude Tag's record of the workspace last changed. It advances on every change to a setting, and can also advance when data that no response exposes changes, so a later value means the workspace should be read again, not necessarily that a setting changed. Attaching or detaching a Bundle does not by itself change it.
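
Because `id` changes when a workspace is removed and set up again, one option is to key results by Slack's identifier instead. The sketch below assumes the Anthropic provider is already configured and that each Slack identifier appears at most once in `items`; the `all` and `workspaces_by_slack_id` labels are hypothetical.

```terraform
# Assumes the Anthropic provider is already configured.
data "anthropic_beta_claude_tag_slack_workspaces" "all" {}

# Hypothetical output name.
output "workspaces_by_slack_id" {
  # Assumes Slack identifiers are unique across `items`; a duplicate key would be an error.
  value = {
    for ws in data.anthropic_beta_claude_tag_slack_workspaces.all.items :
    ws.slack.workspace_id => {
      id         = ws.id
      created_at = ws.created_at
      updated_at = ws.updated_at
    }
  }
}
```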

<a id="nestedatt--items--settings"></a>
### Nested Schema for `items.settings`

Read-Only:

- `enabled` (Boolean) Whether Claude is turned on. The value comes from the nearest settings level that sets it.
- `environment_id` (String) The identifier of the environment Claude's sessions run in, starting with `env_`, or of a self-hosted runner pool, starting with `ccpool_`. The value comes from the nearest settings level that sets it.
- `guest_policy` (Attributes) What Claude does in a channel while a Slack guest is in it. The value comes from the nearest settings level that sets it. (see [below for nested schema](#nestedatt--items--settings--guest_policy))
- `instructions` (String) Instructions for Claude. Instructions are cumulative: the text from every settings level that sets them is joined, broadest level first.
- `model` (String) The model Claude uses: a model identifier or the name of a model line. The value comes from the nearest settings level that sets it. When no level sets it, Claude uses the product's default model.
- `reply_mode` (Attributes) How Claude takes part in a channel. Only a channel stores a reply mode, and no settings level passes one on, so it is always null on a workspace. On a channel, null means no reply mode is stored yet: Claude then follows the reply mode chosen in Slack if there is one, and `automatic` otherwise. A stored reply mode can be changed but never cleared. (see [below for nested schema](#nestedatt--items--settings--reply_mode))
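
The sketch below summarizes the settings that apply in each workspace and uses the `ccpool_` prefix to tell a self-hosted runner pool from an environment. It assumes the Anthropic provider is already configured, that an unset `environment_id` is null, and Terraform 1.3 or later for `startswith`; the `effective`, `effective_settings`, and `environment_kind` names and the label strings are hypothetical.

```terraform
# Assumes the Anthropic provider is already configured.
data "anthropic_beta_claude_tag_slack_workspaces" "effective" {
  include_inherited = true
}

# Hypothetical output name.
output "effective_settings" {
  value = {
    for ws in data.anthropic_beta_claude_tag_slack_workspaces.effective.items :
    ws.id => {
      enabled = ws.settings.enabled
      model   = ws.settings.model

      # Hypothetical labels; assumes an unset `environment_id` is null.
      environment_kind = (
        ws.settings.environment_id == null ? "unset" :
        startswith(ws.settings.environment_id, "ccpool_") ? "self_hosted_pool" : "environment"
      )
    }
  }
}
```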

<a id="nestedatt--items--settings--guest_policy"></a>
### Nested Schema for `items.settings.guest_policy`

Read-Only:

- `allow` (Attributes) (see [below for nested schema](#nestedatt--items--settings--guest_policy--allow))
- `channel_only` (Attributes) (see [below for nested schema](#nestedatt--items--settings--guest_policy--channel_only))
- `restrict` (Attributes) (see [below for nested schema](#nestedatt--items--settings--guest_policy--restrict))
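
These three attributes carry no fields of their own. A guest policy is one of `allow`, `channel_only`, and `restrict`, so the policy is indicated by which one is present. The sketch below assumes the Anthropic provider is already configured; the `guests` and `guest_policies` labels are hypothetical.

```terraform
# Assumes the Anthropic provider is already configured.
data "anthropic_beta_claude_tag_slack_workspaces" "guests" {
  include_inherited = true
}

# Hypothetical output name.
output "guest_policies" {
  value = {
    for ws in data.anthropic_beta_claude_tag_slack_workspaces.guests.items :
    # The policy is one of the three members; `one` errors if several are non-null.
    ws.id => one([for name, policy in ws.settings.guest_policy : name if policy != null])
    if ws.settings.guest_policy != null
  }
}
```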

<a id="nestedatt--items--settings--guest_policy--allow"></a>
### Nested Schema for `items.settings.guest_policy.allow`


<a id="nestedatt--items--settings--guest_policy--channel_only"></a>
### Nested Schema for `items.settings.guest_policy.channel_only`


<a id="nestedatt--items--settings--guest_policy--restrict"></a>
### Nested Schema for `items.settings.guest_policy.restrict`



<a id="nestedatt--items--settings--reply_mode"></a>
### Nested Schema for `items.settings.reply_mode`

Read-Only:

- `always_awake` (Attributes) (see [below for nested schema](#nestedatt--items--settings--reply_mode--always_awake))
- `automatic` (Attributes) (see [below for nested schema](#nestedatt--items--settings--reply_mode--automatic))
- `mention_only` (Attributes) (see [below for nested schema](#nestedatt--items--settings--reply_mode--mention_only))
- `thread` (Attributes) (see [below for nested schema](#nestedatt--items--settings--reply_mode--thread))

<a id="nestedatt--items--settings--reply_mode--always_awake"></a>
### Nested Schema for `items.settings.reply_mode.always_awake`


<a id="nestedatt--items--settings--reply_mode--automatic"></a>
### Nested Schema for `items.settings.reply_mode.automatic`


<a id="nestedatt--items--settings--reply_mode--mention_only"></a>
### Nested Schema for `items.settings.reply_mode.mention_only`


<a id="nestedatt--items--settings--reply_mode--thread"></a>
### Nested Schema for `items.settings.reply_mode.thread`




<a id="nestedatt--items--slack"></a>
### Nested Schema for `items.slack`

Read-Only:

- `workspace_id` (String) Slack's identifier for the workspace, starting with `T`, such as `T0123ABCD`.


<a id="nestedatt--items--sources"></a>
### Nested Schema for `items.sources`

Read-Only:

- `enabled` (Attributes) The settings level `enabled` comes from. (see [below for nested schema](#nestedatt--items--sources--enabled))
- `environment_id` (Attributes) The settings level `environment_id` comes from. (see [below for nested schema](#nestedatt--items--sources--environment_id))
- `guest_policy` (Attributes) The settings level `guest_policy` comes from. (see [below for nested schema](#nestedatt--items--sources--guest_policy))
- `instructions` (Attributes List) Every settings level that contributes text to `instructions`, in the order the text is joined (broadest first). Empty when no level contributes. (see [below for nested schema](#nestedatt--items--sources--instructions))
- `model` (Attributes) The settings level `model` comes from. (see [below for nested schema](#nestedatt--items--sources--model))
- `reply_mode` (Attributes) The settings level `reply_mode` comes from: the channel, when it stores one. With `include_inherited = true` and no stored reply mode, the level is `default`. (see [below for nested schema](#nestedatt--items--sources--reply_mode))
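
To see which level supplies each single-valued setting, one approach is to pick out the non-null member of each source. This sketch assumes that exactly one level attribute (such as `default` or `slack_workspace`) is non-null per source, and that the Anthropic provider is already configured; the `origins` and `setting_sources` labels are hypothetical.

```terraform
# Assumes the Anthropic provider is already configured.
data "anthropic_beta_claude_tag_slack_workspaces" "origins" {
  # With this set, every member of `sources` names a settings level.
  include_inherited = true
}

# Hypothetical output name.
output "setting_sources" {
  value = {
    for ws in data.anthropic_beta_claude_tag_slack_workspaces.origins.items :
    ws.id => {
      for setting in ["enabled", "environment_id", "guest_policy", "model", "reply_mode"] :
      # Assumes one non-null level attribute per source and returns its name.
      setting => one([for level, detail in ws.sources[setting] : level if detail != null])
    }
  }
}
```

`instructions` is left out of the list because it is a list of levels rather than a single level.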

<a id="nestedatt--items--sources--enabled"></a>
### Nested Schema for `items.sources.enabled`

Read-Only:

- `default` (Attributes) (see [below for nested schema](#nestedatt--items--sources--enabled--default))
- `slack_channel` (Attributes) (see [below for nested schema](#nestedatt--items--sources--enabled--slack_channel))
- `slack_default` (Attributes) (see [below for nested schema](#nestedatt--items--sources--enabled--slack_default))
- `slack_grid_channel` (Attributes) (see [below for nested schema](#nestedatt--items--sources--enabled--slack_grid_channel))
- `slack_parent_channel` (Attributes) (see [below for nested schema](#nestedatt--items--sources--enabled--slack_parent_channel))
- `slack_workspace` (Attributes) (see [below for nested schema](#nestedatt--items--sources--enabled--slack_workspace))
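
As a small sketch, a single level attribute can also serve as a filter, here to list the workspaces that set `enabled` themselves instead of inheriting it. It assumes `slack_workspace` is null unless the value comes from the workspace, and that the Anthropic provider is already configured; the `enabled_origin` and `workspaces_setting_enabled` labels are hypothetical.

```terraform
# Assumes the Anthropic provider is already configured.
data "anthropic_beta_claude_tag_slack_workspaces" "enabled_origin" {
  include_inherited = true
}

# Hypothetical output name.
output "workspaces_setting_enabled" {
  value = [
    for ws in data.anthropic_beta_claude_tag_slack_workspaces.enabled_origin.items :
    # Assumes `slack_workspace` is non-null only when the workspace supplies the value.
    ws.id if ws.sources.enabled.slack_workspace != null
  ]
}
```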

<a id="nestedatt--items--sources--enabled--default"></a>
### Nested Schema for `items.sources.enabled.default`


<a id="nestedatt--items--sources--enabled--slack_channel"></a>
### Nested Schema for `items.sources.enabled.slack_channel`

Read-Only:

- `slack_channel_id` (String) The channel's identifier, starting with `slch_`.


<a id="nestedatt--items--sources--enabled--slack_default"></a>
### Nested Schema for `items.sources.enabled.slack_default`


<a id="nestedatt--items--sources--enabled--slack_grid_channel"></a>
### Nested Schema for `items.sources.enabled.slack_grid_channel`

Read-Only:

- `slack` (Attributes) Slack's own identifiers for the channel as it appears under another workspace. (see [below for nested schema](#nestedatt--items--sources--enabled--slack_grid_channel--slack))

<a id="nestedatt--items--sources--enabled--slack_grid_channel--slack"></a>
### Nested Schema for `items.sources.enabled.slack_grid_channel.slack`

Read-Only:

- `channel_id` (String) Slack's identifier for the channel, starting with `C` or `G`, such as `C0456EFGH`.
- `workspace_id` (String) Slack's identifier for the workspace the channel is in, starting with `T`, such as `T0123ABCD`.



<a id="nestedatt--items--sources--enabled--slack_parent_channel"></a>
### Nested Schema for `items.sources.enabled.slack_parent_channel`

Read-Only:

- `slack_channel_id` (String) The parent channel's identifier, starting with `slch_`.


<a id="nestedatt--items--sources--enabled--slack_workspace"></a>
### Nested Schema for `items.sources.enabled.slack_workspace`

Read-Only:

- `slack_workspace_id` (String) The workspace's identifier, starting with `slws_`.



<a id="nestedatt--items--sources--environment_id"></a>
### Nested Schema for `items.sources.environment_id`

Read-Only:

- `default` (Attributes) (see [below for nested schema](#nestedatt--items--sources--environment_id--default))
- `slack_channel` (Attributes) (see [below for nested schema](#nestedatt--items--sources--environment_id--slack_channel))
- `slack_default` (Attributes) (see [below for nested schema](#nestedatt--items--sources--environment_id--slack_default))
- `slack_grid_channel` (Attributes) (see [below for nested schema](#nestedatt--items--sources--environment_id--slack_grid_channel))
- `slack_parent_channel` (Attributes) (see [below for nested schema](#nestedatt--items--sources--environment_id--slack_parent_channel))
- `slack_workspace` (Attributes) (see [below for nested schema](#nestedatt--items--sources--environment_id--slack_workspace))

<a id="nestedatt--items--sources--environment_id--default"></a>
### Nested Schema for `items.sources.environment_id.default`


<a id="nestedatt--items--sources--environment_id--slack_channel"></a>
### Nested Schema for `items.sources.environment_id.slack_channel`

Read-Only:

- `slack_channel_id` (String) The channel's identifier, starting with `slch_`.


<a id="nestedatt--items--sources--environment_id--slack_default"></a>
### Nested Schema for `items.sources.environment_id.slack_default`


<a id="nestedatt--items--sources--environment_id--slack_grid_channel"></a>
### Nested Schema for `items.sources.environment_id.slack_grid_channel`

Read-Only:

- `slack` (Attributes) Slack's own identifiers for the channel as it appears under another workspace. (see [below for nested schema](#nestedatt--items--sources--environment_id--slack_grid_channel--slack))

<a id="nestedatt--items--sources--environment_id--slack_grid_channel--slack"></a>
### Nested Schema for `items.sources.environment_id.slack_grid_channel.slack`

Read-Only:

- `channel_id` (String) Slack's identifier for the channel, starting with `C` or `G`, such as `C0456EFGH`.
- `workspace_id` (String) Slack's identifier for the workspace the channel is in, starting with `T`, such as `T0123ABCD`.



<a id="nestedatt--items--sources--environment_id--slack_parent_channel"></a>
### Nested Schema for `items.sources.environment_id.slack_parent_channel`

Read-Only:

- `slack_channel_id` (String) The parent channel's identifier, starting with `slch_`.


<a id="nestedatt--items--sources--environment_id--slack_workspace"></a>
### Nested Schema for `items.sources.environment_id.slack_workspace`

Read-Only:

- `slack_workspace_id` (String) The workspace's identifier, starting with `slws_`.



<a id="nestedatt--items--sources--guest_policy"></a>
### Nested Schema for `items.sources.guest_policy`

Read-Only:

- `default` (Attributes) (see [below for nested schema](#nestedatt--items--sources--guest_policy--default))
- `slack_channel` (Attributes) (see [below for nested schema](#nestedatt--items--sources--guest_policy--slack_channel))
- `slack_default` (Attributes) (see [below for nested schema](#nestedatt--items--sources--guest_policy--slack_default))
- `slack_grid_channel` (Attributes) (see [below for nested schema](#nestedatt--items--sources--guest_policy--slack_grid_channel))
- `slack_parent_channel` (Attributes) (see [below for nested schema](#nestedatt--items--sources--guest_policy--slack_parent_channel))
- `slack_workspace` (Attributes) (see [below for nested schema](#nestedatt--items--sources--guest_policy--slack_workspace))

<a id="nestedatt--items--sources--guest_policy--default"></a>
### Nested Schema for `items.sources.guest_policy.default`


<a id="nestedatt--items--sources--guest_policy--slack_channel"></a>
### Nested Schema for `items.sources.guest_policy.slack_channel`

Read-Only:

- `slack_channel_id` (String) The channel's identifier, starting with `slch_`.


<a id="nestedatt--items--sources--guest_policy--slack_default"></a>
### Nested Schema for `items.sources.guest_policy.slack_default`


<a id="nestedatt--items--sources--guest_policy--slack_grid_channel"></a>
### Nested Schema for `items.sources.guest_policy.slack_grid_channel`

Read-Only:

- `slack` (Attributes) Slack's own identifiers for the channel as it appears under another workspace. (see [below for nested schema](#nestedatt--items--sources--guest_policy--slack_grid_channel--slack))

<a id="nestedatt--items--sources--guest_policy--slack_grid_channel--slack"></a>
### Nested Schema for `items.sources.guest_policy.slack_grid_channel.slack`

Read-Only:

- `channel_id` (String) Slack's identifier for the channel, starting with `C` or `G`, such as `C0456EFGH`.
- `workspace_id` (String) Slack's identifier for the workspace the channel is in, starting with `T`, such as `T0123ABCD`.



<a id="nestedatt--items--sources--guest_policy--slack_parent_channel"></a>
### Nested Schema for `items.sources.guest_policy.slack_parent_channel`

Read-Only:

- `slack_channel_id` (String) The parent channel's identifier, starting with `slch_`.


<a id="nestedatt--items--sources--guest_policy--slack_workspace"></a>
### Nested Schema for `items.sources.guest_policy.slack_workspace`

Read-Only:

- `slack_workspace_id` (String) The workspace's identifier, starting with `slws_`.



<a id="nestedatt--items--sources--instructions"></a>
### Nested Schema for `items.sources.instructions`

Read-Only:

- `default` (Attributes) (see [below for nested schema](#nestedatt--items--sources--instructions--default))
- `slack_channel` (Attributes) (see [below for nested schema](#nestedatt--items--sources--instructions--slack_channel))
- `slack_default` (Attributes) (see [below for nested schema](#nestedatt--items--sources--instructions--slack_default))
- `slack_grid_channel` (Attributes) (see [below for nested schema](#nestedatt--items--sources--instructions--slack_grid_channel))
- `slack_parent_channel` (Attributes) (see [below for nested schema](#nestedatt--items--sources--instructions--slack_parent_channel))
- `slack_workspace` (Attributes) (see [below for nested schema](#nestedatt--items--sources--instructions--slack_workspace))
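
Since `sources.instructions` is an ordered list, it can show the order in which instruction text is joined. The sketch below assumes each list element has exactly one non-null level attribute and that the Anthropic provider is already configured; the `instruction_origin` and `instruction_levels` labels are hypothetical.

```terraform
# Assumes the Anthropic provider is already configured.
data "anthropic_beta_claude_tag_slack_workspaces" "instruction_origin" {
  include_inherited = true
}

# Hypothetical output name.
output "instruction_levels" {
  value = {
    for ws in data.anthropic_beta_claude_tag_slack_workspaces.instruction_origin.items :
    ws.id => [
      # Keeps the list order, so level names appear broadest first.
      for source in ws.sources.instructions :
      # Assumes one non-null level attribute per element.
      one([for level, detail in source : level if detail != null])
    ]
  }
}
```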

<a id="nestedatt--items--sources--instructions--default"></a>
### Nested Schema for `items.sources.instructions.default`


<a id="nestedatt--items--sources--instructions--slack_channel"></a>
### Nested Schema for `items.sources.instructions.slack_channel`

Read-Only:

- `slack_channel_id` (String) The channel's identifier, starting with `slch_`.


<a id="nestedatt--items--sources--instructions--slack_default"></a>
### Nested Schema for `items.sources.instructions.slack_default`


<a id="nestedatt--items--sources--instructions--slack_grid_channel"></a>
### Nested Schema for `items.sources.instructions.slack_grid_channel`

Read-Only:

- `slack` (Attributes) Slack's own identifiers for the channel as it appears under another workspace. (see [below for nested schema](#nestedatt--items--sources--instructions--slack_grid_channel--slack))

<a id="nestedatt--items--sources--instructions--slack_grid_channel--slack"></a>
### Nested Schema for `items.sources.instructions.slack_grid_channel.slack`

Read-Only:

- `channel_id` (String) Slack's identifier for the channel, starting with `C` or `G`, such as `C0456EFGH`.
- `workspace_id` (String) Slack's identifier for the workspace the channel is in, starting with `T`, such as `T0123ABCD`.



<a id="nestedatt--items--sources--instructions--slack_parent_channel"></a>
### Nested Schema for `items.sources.instructions.slack_parent_channel`

Read-Only:

- `slack_channel_id` (String) The parent channel's identifier, starting with `slch_`.


<a id="nestedatt--items--sources--instructions--slack_workspace"></a>
### Nested Schema for `items.sources.instructions.slack_workspace`

Read-Only:

- `slack_workspace_id` (String) The workspace's identifier, starting with `slws_`.



<a id="nestedatt--items--sources--model"></a>
### Nested Schema for `items.sources.model`

Read-Only:

- `default` (Attributes) (see [below for nested schema](#nestedatt--items--sources--model--default))
- `slack_channel` (Attributes) (see [below for nested schema](#nestedatt--items--sources--model--slack_channel))
- `slack_default` (Attributes) (see [below for nested schema](#nestedatt--items--sources--model--slack_default))
- `slack_grid_channel` (Attributes) (see [below for nested schema](#nestedatt--items--sources--model--slack_grid_channel))
- `slack_parent_channel` (Attributes) (see [below for nested schema](#nestedatt--items--sources--model--slack_parent_channel))
- `slack_workspace` (Attributes) (see [below for nested schema](#nestedatt--items--sources--model--slack_workspace))

<a id="nestedatt--items--sources--model--default"></a>
### Nested Schema for `items.sources.model.default`


<a id="nestedatt--items--sources--model--slack_channel"></a>
### Nested Schema for `items.sources.model.slack_channel`

Read-Only:

- `slack_channel_id` (String) The channel's identifier, starting with `slch_`.


<a id="nestedatt--items--sources--model--slack_default"></a>
### Nested Schema for `items.sources.model.slack_default`


<a id="nestedatt--items--sources--model--slack_grid_channel"></a>
### Nested Schema for `items.sources.model.slack_grid_channel`

Read-Only:

- `slack` (Attributes) Slack's own identifiers for the channel as it appears under another workspace. (see [below for nested schema](#nestedatt--items--sources--model--slack_grid_channel--slack))

<a id="nestedatt--items--sources--model--slack_grid_channel--slack"></a>
### Nested Schema for `items.sources.model.slack_grid_channel.slack`

Read-Only:

- `channel_id` (String) Slack's identifier for the channel, starting with `C` or `G`, such as `C0456EFGH`.
- `workspace_id` (String) Slack's identifier for the workspace the channel is in, starting with `T`, such as `T0123ABCD`.



<a id="nestedatt--items--sources--model--slack_parent_channel"></a>
### Nested Schema for `items.sources.model.slack_parent_channel`

Read-Only:

- `slack_channel_id` (String) The parent channel's identifier, starting with `slch_`.


<a id="nestedatt--items--sources--model--slack_workspace"></a>
### Nested Schema for `items.sources.model.slack_workspace`

Read-Only:

- `slack_workspace_id` (String) The workspace's identifier, starting with `slws_`.



<a id="nestedatt--items--sources--reply_mode"></a>
### Nested Schema for `items.sources.reply_mode`

Read-Only:

- `default` (Attributes) (see [below for nested schema](#nestedatt--items--sources--reply_mode--default))
- `slack_channel` (Attributes) (see [below for nested schema](#nestedatt--items--sources--reply_mode--slack_channel))
- `slack_default` (Attributes) (see [below for nested schema](#nestedatt--items--sources--reply_mode--slack_default))
- `slack_grid_channel` (Attributes) (see [below for nested schema](#nestedatt--items--sources--reply_mode--slack_grid_channel))
- `slack_parent_channel` (Attributes) (see [below for nested schema](#nestedatt--items--sources--reply_mode--slack_parent_channel))
- `slack_workspace` (Attributes) (see [below for nested schema](#nestedatt--items--sources--reply_mode--slack_workspace))

<a id="nestedatt--items--sources--reply_mode--default"></a>
### Nested Schema for `items.sources.reply_mode.default`


<a id="nestedatt--items--sources--reply_mode--slack_channel"></a>
### Nested Schema for `items.sources.reply_mode.slack_channel`

Read-Only:

- `slack_channel_id` (String) The channel's identifier, starting with `slch_`.


<a id="nestedatt--items--sources--reply_mode--slack_default"></a>
### Nested Schema for `items.sources.reply_mode.slack_default`


<a id="nestedatt--items--sources--reply_mode--slack_grid_channel"></a>
### Nested Schema for `items.sources.reply_mode.slack_grid_channel`

Read-Only:

- `slack` (Attributes) Slack's own identifiers for the channel as it appears under another workspace. (see [below for nested schema](#nestedatt--items--sources--reply_mode--slack_grid_channel--slack))

<a id="nestedatt--items--sources--reply_mode--slack_grid_channel--slack"></a>
### Nested Schema for `items.sources.reply_mode.slack_grid_channel.slack`

Read-Only:

- `channel_id` (String) Slack's identifier for the channel, starting with `C` or `G`, such as `C0456EFGH`.
- `workspace_id` (String) Slack's identifier for the workspace the channel is in, starting with `T`, such as `T0123ABCD`.



<a id="nestedatt--items--sources--reply_mode--slack_parent_channel"></a>
### Nested Schema for `items.sources.reply_mode.slack_parent_channel`

Read-Only:

- `slack_channel_id` (String) The parent channel's identifier, starting with `slch_`.


<a id="nestedatt--items--sources--reply_mode--slack_workspace"></a>
### Nested Schema for `items.sources.reply_mode.slack_workspace`

Read-Only:

- `slack_workspace_id` (String) The workspace's identifier, starting with `slws_`.
