---
# generated by https://github.com/hashicorp/terraform-plugin-docs
page_title: "anthropic_beta_deployment Data Source - Anthropic"
subcategory: ""
description: |-
  A deployment is a configured instance of an agent. It binds the agent to everything needed to run it autonomously: an environment, credentials, initial events, and an optional schedule.
---

# anthropic_beta_deployment (Data Source)

A deployment is a configured instance of an agent. It binds the agent to everything needed to run it autonomously: an environment, credentials, initial events, and an optional schedule.



<!-- schema generated by tfplugindocs -->
## Schema

### Optional

- `betas` (List of String) Values to send in the `anthropic-beta` header, in addition to `managed-agents-2026-04-01` (always sent) and the provider's `betas`.
- `deployment_id` (String) Unique identifier of the deployment.
- `find_one_by` (Attributes) (see [below for nested schema](#nestedatt--find_one_by))
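
A minimal sketch of a lookup by ID. It assumes the provider is already configured and that `deployment_id` and `find_one_by` are alternative ways to select a deployment, which the schema suggests but does not state. The variable, the `by_id` label, and the output name are hypothetical.

```terraform
# Hypothetical input: the ID of an existing deployment.
variable "deployment_id" {
  type = string
}

# Assumption: deployment_id alone is enough to select the deployment.
data "anthropic_beta_deployment" "by_id" {
  deployment_id = var.deployment_id
}

# Hypothetical output collecting a few read-only attributes.
output "deployment_summary" {
  value = {
    name           = data.anthropic_beta_deployment.by_id.name
    environment_id = data.anthropic_beta_deployment.by_id.environment_id
    agent_id       = data.anthropic_beta_deployment.by_id.agent.id
    agent_version  = data.anthropic_beta_deployment.by_id.agent.version
  }
}
```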

### Read-Only

- `agent` (Attributes) Reference to the agent this deployment runs, resolved to a concrete version. (see [below for nested schema](#nestedatt--agent))
- `archived_at` (String) Time the deployment was archived. Null if not archived.
- `async_tools` (Attributes) Whether the agent can keep working and respond to messages while its tool calls run. Applies to each session created from this deployment. (see [below for nested schema](#nestedatt--async_tools))
- `budget` (Attributes) Spend ceiling applied to each session created from this deployment. Absent when no budget is set. (see [below for nested schema](#nestedatt--budget))
- `created_at` (String) Time the deployment was created.
- `description` (String) Description of what the deployment does.
- `environment_id` (String) ID of the `environment` where sessions run.
- `id` (String) Unique identifier of the deployment.
- `initial_events` (Attributes List) Events sent to each session immediately after creation. (see [below for nested schema](#nestedatt--initial_events))
- `metadata` (Map of String) Arbitrary key-value metadata. Maximum 16 pairs.
- `name` (String) Human-readable name.
- `paused_reason` (Attributes) Why the deployment is `paused`. Non-null exactly when `status` is `paused`; null otherwise. (see [below for nested schema](#nestedatt--paused_reason))
- `resources` (Attributes List) Resources attached to sessions created from this deployment. Echoes the configured input, excluding write-only credentials. (see [below for nested schema](#nestedatt--resources))
- `schedule` (Attributes) Recurring cron schedule. When set, the deployment runs on the schedule; when null, it runs only when triggered manually. The cron variant includes computed timestamps (next fire times, last run). (see [below for nested schema](#nestedatt--schedule))
- `status` (String) Computed status of the deployment: `active` or `paused`. Archived deployments report `active` with `archived_at` set.
Available values: "active", "paused".
- `updated_at` (String) Time the deployment was last updated.
- `vault_ids` (List of String) Vault IDs supplying stored credentials for sessions created from this deployment.
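
Because archived deployments still report `status = "active"`, `status` alone does not show whether a deployment is live. One possible way to combine it with `archived_at` is sketched here; the variable, the `state` label, the derived `"archived"` value, and the output name are hypothetical.

```terraform
# Hypothetical input: the ID of an existing deployment.
variable "deployment_id" {
  type = string
}

data "anthropic_beta_deployment" "state" {
  deployment_id = var.deployment_id
}

# Check archived_at first, since archived deployments report "active".
# "archived" is a label chosen for this example, not a status value from the API.
output "effective_state" {
  value = (
    data.anthropic_beta_deployment.state.archived_at != null
    ? "archived"
    : data.anthropic_beta_deployment.state.status
  )
}
```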

<a id="nestedatt--find_one_by"></a>
### Nested Schema for `find_one_by`

Optional:

- `agent_id` (String) Filter by agent ID.
- `created_at_gte` (String) Return deployments created at or after this time (inclusive).
- `created_at_lte` (String) Return deployments created at or before this time (inclusive).
- `include_archived` (Boolean) When true, includes archived deployments. Default: false (exclude archived).
- `status` (String) Filter by status: `active` or `paused`. Omit to match both. To include archived deployments, use `include_archived` instead; `status` and `include_archived` cannot be combined.
Available values: "active", "paused".
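
A minimal sketch of a filtered lookup. It assumes that timestamps use RFC 3339 format and that the filters narrow the result to a single deployment; the schema does not describe what happens with zero or multiple matches. The variable, the `filtered` label, the date, and the output name are hypothetical.

```terraform
# Hypothetical input: the agent whose deployment should be found.
variable "agent_id" {
  type = string
}

data "anthropic_beta_deployment" "filtered" {
  find_one_by = {
    agent_id = var.agent_id

    # status is set, so include_archived is left unset (they cannot be combined).
    status = "active"

    # Assumption: RFC 3339 timestamp. The date itself is a placeholder.
    created_at_gte = "2026-01-01T00:00:00Z"
  }
}

output "found_deployment_id" {
  value = data.anthropic_beta_deployment.filtered.id
}
```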


<a id="nestedatt--agent"></a>
### Nested Schema for `agent`

Read-Only:

- `id` (String) ID of the agent.
- `version` (Number) Resolved version of the agent.


<a id="nestedatt--async_tools"></a>
### Nested Schema for `async_tools`

Read-Only:

- `disabled` (Attributes) (see [below for nested schema](#nestedatt--async_tools--disabled))
- `enabled` (Attributes) (see [below for nested schema](#nestedatt--async_tools--enabled))
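
Neither `disabled` nor `enabled` lists any nested attributes; the setting takes the form `{ enabled = {} }` or `{ disabled = {} }`, so it shows up as whichever of the two is non-null. A minimal sketch; the variable, the `tools` label, and the output name are hypothetical.

```terraform
# Hypothetical input: the ID of an existing deployment.
variable "deployment_id" {
  type = string
}

data "anthropic_beta_deployment" "tools" {
  deployment_id = var.deployment_id
}

# async_tools is either { enabled = {} } or { disabled = {} }.
# try() yields null if async_tools itself is null.
output "async_tools_enabled" {
  value = try(data.anthropic_beta_deployment.tools.async_tools.enabled != null, null)
}
```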

<a id="nestedatt--async_tools--disabled"></a>
### Nested Schema for `async_tools.disabled`


<a id="nestedatt--async_tools--enabled"></a>
### Nested Schema for `async_tools.enabled`



<a id="nestedatt--budget"></a>
### Nested Schema for `budget`

Read-Only:

- `limit` (Attributes) (see [below for nested schema](#nestedatt--budget--limit))

<a id="nestedatt--budget--limit"></a>
### Nested Schema for `budget.limit`

Read-Only:

- `max_list_cost` (Attributes) Maximum list cost the session may accrue. List price is used regardless of any negotiated discount, so the cap triggers at or before the point where the actual charge reaches this amount. (see [below for nested schema](#nestedatt--budget--limit--max_list_cost))

<a id="nestedatt--budget--limit--max_list_cost"></a>
### Nested Schema for `budget.limit.max_list_cost`

Read-Only:

- `amount` (String) Amount in minor units of the currency, as an integer decimal string with no leading zeros: "2500" is $25.00 and "50" is fifty cents. A string rather than a number so no float rounding is ever applied.
- `currency` (String) Uppercase ISO-4217 currency code. `USD` is the only currency currently supported; the accepted set is closed and grows only when a new currency is priced.
Available values: "USD".
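
Since `amount` is in minor units, it needs converting before display. A minimal sketch that splits it into whole and fractional parts, assuming 100 minor units per major unit (true for `USD`); the variable, the `budget` label, and the local and output names are hypothetical.

```terraform
# Hypothetical input: the ID of an existing deployment.
variable "deployment_id" {
  type = string
}

data "anthropic_beta_deployment" "budget" {
  deployment_id = var.deployment_id
}

locals {
  # null when no budget is set.
  max_cost = try(data.anthropic_beta_deployment.budget.budget.limit.max_list_cost, null)
}

# Assumption: 100 minor units per major unit, as with USD.
# An amount of "2500" renders as "25.00 USD"; "50" renders as "0.50 USD".
output "session_budget" {
  value = local.max_cost == null ? "no budget" : format(
    "%d.%02d %s",
    floor(tonumber(local.max_cost.amount) / 100),
    tonumber(local.max_cost.amount) % 100,
    local.max_cost.currency,
  )
}
```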




<a id="nestedatt--initial_events"></a>
### Nested Schema for `initial_events`

Read-Only:

- `system_message` (Attributes) (see [below for nested schema](#nestedatt--initial_events--system_message))
- `user_define_outcome` (Attributes) (see [below for nested schema](#nestedatt--initial_events--user_define_outcome))
- `user_message` (Attributes) (see [below for nested schema](#nestedatt--initial_events--user_message))
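
The three attributes above appear to be alternative event types. Assuming each list element has at most one of them set, the type of every event can be listed as in this sketch; the variable, the `events` label, and the local and output names are hypothetical.

```terraform
# Hypothetical input: the ID of an existing deployment.
variable "deployment_id" {
  type = string
}

data "anthropic_beta_deployment" "events" {
  deployment_id = var.deployment_id
}

locals {
  # Treat a null list as empty so the for expression always has input.
  events = data.anthropic_beta_deployment.events.initial_events == null ? [] : data.anthropic_beta_deployment.events.initial_events
}

# Assumption: at most one attribute per event is non-null.
# one() raises an error if more than one is set.
output "initial_event_types" {
  value = [
    for event in local.events : one([for kind, body in event : kind if body != null])
  ]
}
```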

<a id="nestedatt--initial_events--system_message"></a>
### Nested Schema for `initial_events.system_message`

Read-Only:

- `content` (Attributes List) System content blocks to append. Text-only. (see [below for nested schema](#nestedatt--initial_events--system_message--content))

<a id="nestedatt--initial_events--system_message--content"></a>
### Nested Schema for `initial_events.system_message.content`

Read-Only:

- `text` (Attributes) (see [below for nested schema](#nestedatt--initial_events--system_message--content--text))

<a id="nestedatt--initial_events--system_message--content--text"></a>
### Nested Schema for `initial_events.system_message.content.text`

Read-Only:

- `text` (String) The text content.




<a id="nestedatt--initial_events--user_define_outcome"></a>
### Nested Schema for `initial_events.user_define_outcome`

Read-Only:

- `description` (String) What the agent should produce. This is the task specification.
- `max_iterations` (Number) Maximum number of evaluation and revision cycles before giving up. Default 3, max 20.
- `rubric` (Attributes) How to grade the outcome. Text or file reference. (see [below for nested schema](#nestedatt--initial_events--user_define_outcome--rubric))
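
A minimal sketch that collects the outcome definitions from `initial_events`. It skips entries where `user_define_outcome` is null; the variable, the `outcomes` label, and the local and output names are hypothetical.

```terraform
# Hypothetical input: the ID of an existing deployment.
variable "deployment_id" {
  type = string
}

data "anthropic_beta_deployment" "outcomes" {
  deployment_id = var.deployment_id
}

locals {
  # Treat a null list as empty so the for expression always has input.
  events = data.anthropic_beta_deployment.outcomes.initial_events == null ? [] : data.anthropic_beta_deployment.outcomes.initial_events
}

output "outcomes" {
  value = [
    for event in local.events : {
      description = event.user_define_outcome.description

      max_iterations = event.user_define_outcome.max_iterations

      # null when the rubric is not a file reference.
      rubric_file_id = try(event.user_define_outcome.rubric.file.file_id, null)
    } if event.user_define_outcome != null
  ]
}
```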

<a id="nestedatt--initial_events--user_define_outcome--rubric"></a>
### Nested Schema for `initial_events.user_define_outcome.rubric`

Read-Only:

- `file` (Attributes) (see [below for nested schema](#nestedatt--initial_events--user_define_outcome--rubric--file))
- `text` (Attributes) (see [below for nested schema](#nestedatt--initial_events--user_define_outcome--rubric--text))

<a id="nestedatt--initial_events--user_define_outcome--rubric--file"></a>
### Nested Schema for `initial_events.user_define_outcome.rubric.file`

Read-Only:

- `file_id` (String) ID of the rubric file.


<a id="nestedatt--initial_events--user_define_outcome--rubric--text"></a>
### Nested Schema for `initial_events.user_define_outcome.rubric.text`

Read-Only:

- `content` (String) Rubric content, in plain text or Markdown. The grader treats it as freeform text.




<a id="nestedatt--initial_events--user_message"></a>
### Nested Schema for `initial_events.user_message`

Read-Only:

- `content` (Attributes List) Array of content blocks for the user message. (see [below for nested schema](#nestedatt--initial_events--user_message--content))

<a id="nestedatt--initial_events--user_message--content"></a>
### Nested Schema for `initial_events.user_message.content`

Read-Only:

- `document` (Attributes) (see [below for nested schema](#nestedatt--initial_events--user_message--content--document))
- `image` (Attributes) (see [below for nested schema](#nestedatt--initial_events--user_message--content--image))
- `text` (Attributes) (see [below for nested schema](#nestedatt--initial_events--user_message--content--text))
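
User message content can mix documents, images, and text. This sketch extracts only the text blocks, assuming that `text` is null for document and image blocks and that `user_message` is null for other event types; the variable, the `messages` label, and the local and output names are hypothetical.

```terraform
# Hypothetical input: the ID of an existing deployment.
variable "deployment_id" {
  type = string
}

data "anthropic_beta_deployment" "messages" {
  deployment_id = var.deployment_id
}

locals {
  # Treat a null list as empty so the for expression always has input.
  events = data.anthropic_beta_deployment.messages.initial_events == null ? [] : data.anthropic_beta_deployment.messages.initial_events
}

# Assumption: non-text blocks have a null "text" attribute, so they are skipped.
# flatten() merges the per-message lists into a single list of strings.
output "user_message_text" {
  value = flatten([
    for event in local.events : [
      for block in event.user_message.content : block.text.text if block.text != null
    ] if event.user_message != null
  ])
}
```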

<a id="nestedatt--initial_events--user_message--content--document"></a>
### Nested Schema for `initial_events.user_message.content.document`

Read-Only:

- `context` (String) Additional context about the document for the model.
- `source` (Attributes) The source of the document data. (see [below for nested schema](#nestedatt--initial_events--user_message--content--document--source))
- `title` (String) The title of the document.

<a id="nestedatt--initial_events--user_message--content--document--source"></a>
### Nested Schema for `initial_events.user_message.content.document.source`

Read-Only:

- `base64` (Attributes) (see [below for nested schema](#nestedatt--initial_events--user_message--content--document--source--base64))
- `file` (Attributes) (see [below for nested schema](#nestedatt--initial_events--user_message--content--document--source--file))
- `text` (Attributes) (see [below for nested schema](#nestedatt--initial_events--user_message--content--document--source--text))
- `url` (Attributes) (see [below for nested schema](#nestedatt--initial_events--user_message--content--document--source--url))

<a id="nestedatt--initial_events--user_message--content--document--source--base64"></a>
### Nested Schema for `initial_events.user_message.content.document.source.base64`

Read-Only:

- `data` (String) Base64-encoded document data.
- `media_type` (String) MIME type of the document (e.g., "application/pdf").


<a id="nestedatt--initial_events--user_message--content--document--source--file"></a>
### Nested Schema for `initial_events.user_message.content.document.source.file`

Read-Only:

- `file_id` (String) ID of a previously uploaded file.


<a id="nestedatt--initial_events--user_message--content--document--source--text"></a>
### Nested Schema for `initial_events.user_message.content.document.source.text`

Read-Only:

- `data` (String) The plain text content.


<a id="nestedatt--initial_events--user_message--content--document--source--url"></a>
### Nested Schema for `initial_events.user_message.content.document.source.url`

Read-Only:

- `url` (String) URL of the document to fetch.




<a id="nestedatt--initial_events--user_message--content--image"></a>
### Nested Schema for `initial_events.user_message.content.image`

Read-Only:

- `source` (Attributes) The source of the image data. (see [below for nested schema](#nestedatt--initial_events--user_message--content--image--source))

<a id="nestedatt--initial_events--user_message--content--image--source"></a>
### Nested Schema for `initial_events.user_message.content.image.source`

Read-Only:

- `base64` (Attributes) (see [below for nested schema](#nestedatt--initial_events--user_message--content--image--source--base64))
- `file` (Attributes) (see [below for nested schema](#nestedatt--initial_events--user_message--content--image--source--file))
- `url` (Attributes) (see [below for nested schema](#nestedatt--initial_events--user_message--content--image--source--url))

<a id="nestedatt--initial_events--user_message--content--image--source--base64"></a>
### Nested Schema for `initial_events.user_message.content.image.source.base64`

Read-Only:

- `data` (String) Base64-encoded image data.
- `media_type` (String) MIME type of the image (e.g., "image/png", "image/jpeg", "image/gif", "image/webp").


<a id="nestedatt--initial_events--user_message--content--image--source--file"></a>
### Nested Schema for `initial_events.user_message.content.image.source.file`

Read-Only:

- `file_id` (String) ID of a previously uploaded file.


<a id="nestedatt--initial_events--user_message--content--image--source--url"></a>
### Nested Schema for `initial_events.user_message.content.image.source.url`

Read-Only:

- `url` (String) URL of the image to fetch.




<a id="nestedatt--initial_events--user_message--content--text"></a>
### Nested Schema for `initial_events.user_message.content.text`

Read-Only:

- `text` (String) The text content.





<a id="nestedatt--paused_reason"></a>
### Nested Schema for `paused_reason`

Read-Only:

- `error` (Attributes) (see [below for nested schema](#nestedatt--paused_reason--error))
- `manual` (Attributes) (see [below for nested schema](#nestedatt--paused_reason--manual))

<a id="nestedatt--paused_reason--error"></a>
### Nested Schema for `paused_reason.error`

Read-Only:

- `error` (Attributes) The failed run's error. (see [below for nested schema](#nestedatt--paused_reason--error--error))

<a id="nestedatt--paused_reason--error--error"></a>
### Nested Schema for `paused_reason.error.error`

Read-Only:

- `agent_archived_error` (Attributes) (see [below for nested schema](#nestedatt--paused_reason--error--error--agent_archived_error))
- `environment_archived_error` (Attributes) (see [below for nested schema](#nestedatt--paused_reason--error--error--environment_archived_error))
- `environment_not_found_error` (Attributes) (see [below for nested schema](#nestedatt--paused_reason--error--error--environment_not_found_error))
- `file_not_found_error` (Attributes) (see [below for nested schema](#nestedatt--paused_reason--error--error--file_not_found_error))
- `mcp_egress_blocked_error` (Attributes) (see [below for nested schema](#nestedatt--paused_reason--error--error--mcp_egress_blocked_error))
- `memory_store_archived_error` (Attributes) (see [below for nested schema](#nestedatt--paused_reason--error--error--memory_store_archived_error))
- `organization_disabled_error` (Attributes) (see [below for nested schema](#nestedatt--paused_reason--error--error--organization_disabled_error))
- `self_hosted_resources_unsupported_error` (Attributes) (see [below for nested schema](#nestedatt--paused_reason--error--error--self_hosted_resources_unsupported_error))
- `session_resource_not_found_error` (Attributes) (see [below for nested schema](#nestedatt--paused_reason--error--error--session_resource_not_found_error))
- `skill_not_found_error` (Attributes) (see [below for nested schema](#nestedatt--paused_reason--error--error--skill_not_found_error))
- `unknown_error` (Attributes) (see [below for nested schema](#nestedatt--paused_reason--error--error--unknown_error))
- `vault_archived_error` (Attributes) (see [below for nested schema](#nestedatt--paused_reason--error--error--vault_archived_error))
- `vault_not_found_error` (Attributes) (see [below for nested schema](#nestedatt--paused_reason--error--error--vault_not_found_error))
- `workspace_archived_error` (Attributes) (see [below for nested schema](#nestedatt--paused_reason--error--error--workspace_archived_error))
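
None of these error types lists nested attributes, so the cause is presumably identified by which attribute is non-null. A minimal sketch under that assumption, reporting `"manual"`, the error type name, or null; the variable, the `paused` label, and the local and output names are hypothetical.

```terraform
# Hypothetical input: the ID of an existing deployment.
variable "deployment_id" {
  type = string
}

data "anthropic_beta_deployment" "paused" {
  deployment_id = var.deployment_id
}

locals {
  # Non-null exactly when status is "paused".
  reason = data.anthropic_beta_deployment.paused.paused_reason

  # Assumption: exactly one error attribute is non-null on an error pause.
  # try() yields null when there is no error object to inspect.
  error_type = try(one([for name, detail in local.reason.error.error : name if detail != null]), null)
}

# null when the deployment is not paused.
output "pause_cause" {
  value = local.reason == null ? null : (local.reason.manual != null ? "manual" : local.error_type)
}
```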

<a id="nestedatt--paused_reason--error--error--agent_archived_error"></a>
### Nested Schema for `paused_reason.error.error.agent_archived_error`


<a id="nestedatt--paused_reason--error--error--environment_archived_error"></a>
### Nested Schema for `paused_reason.error.error.environment_archived_error`


<a id="nestedatt--paused_reason--error--error--environment_not_found_error"></a>
### Nested Schema for `paused_reason.error.error.environment_not_found_error`


<a id="nestedatt--paused_reason--error--error--file_not_found_error"></a>
### Nested Schema for `paused_reason.error.error.file_not_found_error`


<a id="nestedatt--paused_reason--error--error--mcp_egress_blocked_error"></a>
### Nested Schema for `paused_reason.error.error.mcp_egress_blocked_error`


<a id="nestedatt--paused_reason--error--error--memory_store_archived_error"></a>
### Nested Schema for `paused_reason.error.error.memory_store_archived_error`


<a id="nestedatt--paused_reason--error--error--organization_disabled_error"></a>
### Nested Schema for `paused_reason.error.error.organization_disabled_error`


<a id="nestedatt--paused_reason--error--error--self_hosted_resources_unsupported_error"></a>
### Nested Schema for `paused_reason.error.error.self_hosted_resources_unsupported_error`


<a id="nestedatt--paused_reason--error--error--session_resource_not_found_error"></a>
### Nested Schema for `paused_reason.error.error.session_resource_not_found_error`


<a id="nestedatt--paused_reason--error--error--skill_not_found_error"></a>
### Nested Schema for `paused_reason.error.error.skill_not_found_error`


<a id="nestedatt--paused_reason--error--error--unknown_error"></a>
### Nested Schema for `paused_reason.error.error.unknown_error`


<a id="nestedatt--paused_reason--error--error--vault_archived_error"></a>
### Nested Schema for `paused_reason.error.error.vault_archived_error`


<a id="nestedatt--paused_reason--error--error--vault_not_found_error"></a>
### Nested Schema for `paused_reason.error.error.vault_not_found_error`


<a id="nestedatt--paused_reason--error--error--workspace_archived_error"></a>
### Nested Schema for `paused_reason.error.error.workspace_archived_error`




<a id="nestedatt--paused_reason--manual"></a>
### Nested Schema for `paused_reason.manual`



<a id="nestedatt--resources"></a>
### Nested Schema for `resources`

Read-Only:

- `file` (Attributes) (see [below for nested schema](#nestedatt--resources--file))
- `github_repository` (Attributes) (see [below for nested schema](#nestedatt--resources--github_repository))
- `memory_store` (Attributes) (see [below for nested schema](#nestedatt--resources--memory_store))

<a id="nestedatt--resources--file"></a>
### Nested Schema for `resources.file`

Read-Only:

- `file_id` (String) ID of a previously uploaded file.
- `mount_path` (String) Mount path in the container. Defaults to `/mnt/session/uploads/<file_id>`.


<a id="nestedatt--resources--github_repository"></a>
### Nested Schema for `resources.github_repository`

Read-Only:

- `checkout` (Attributes) Branch or commit to check out. Defaults to the repository's default branch. (see [below for nested schema](#nestedatt--resources--github_repository--checkout))
- `mount_path` (String) Mount path in the container. Defaults to `/workspace/<repo-name>`.
- `url` (String) GitHub URL of the repository.
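
The default mount path for files can be applied as a fallback when listing where resources are mounted. The variable, the `mounts` label, and the local and output names are hypothetical.

```terraform
# Hypothetical input: the ID of an existing deployment.
variable "deployment_id" {
  type = string
}

data "anthropic_beta_deployment" "mounts" {
  deployment_id = var.deployment_id
}

locals {
  # Treat a null list as empty so the for expressions always have input.
  resources = data.anthropic_beta_deployment.mounts.resources == null ? [] : data.anthropic_beta_deployment.mounts.resources
}

output "mount_paths" {
  value = {
    # Fall back to the documented file default when mount_path is not set.
    files = [
      for r in local.resources :
      coalesce(r.file.mount_path, "/mnt/session/uploads/${r.file.file_id}")
      if r.file != null
    ]

    repositories = [
      for r in local.resources :
      r.github_repository.mount_path
      if r.github_repository != null
    ]
  }
}
```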

<a id="nestedatt--resources--github_repository--checkout"></a>
### Nested Schema for `resources.github_repository.checkout`

Read-Only:

- `branch` (Attributes) (see [below for nested schema](#nestedatt--resources--github_repository--checkout--branch))
- `commit` (Attributes) (see [below for nested schema](#nestedatt--resources--github_repository--checkout--commit))

<a id="nestedatt--resources--github_repository--checkout--branch"></a>
### Nested Schema for `resources.github_repository.checkout.branch`

Read-Only:

- `name` (String) Branch name to check out.


<a id="nestedatt--resources--github_repository--checkout--commit"></a>
### Nested Schema for `resources.github_repository.checkout.commit`

Read-Only:

- `sha` (String) Full commit SHA to check out.




<a id="nestedatt--resources--memory_store"></a>
### Nested Schema for `resources.memory_store`

Read-Only:

- `access` (String) Access mode for the mounted store. Defaults to `read_write`. `read_only` mounts the store as a read-only filesystem.
Available values: "read_write", "read_only".
- `instructions` (String) Per-attachment guidance for the agent on how to use this store. Rendered into the memory section of the system prompt. Maximum 4096 characters.
- `memory_store_id` (String) The memory store ID (`memstore_...`). Must belong to the caller's organization and workspace.
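
Because `access` defaults to `read_write`, a configuration that expects read-only stores may want to verify it. A minimal sketch using a Terraform postcondition (Terraform 1.2 or later); the read-only policy itself, the variable, and the `guarded` label are hypothetical.

```terraform
# Hypothetical input: the ID of an existing deployment.
variable "deployment_id" {
  type = string
}

data "anthropic_beta_deployment" "guarded" {
  deployment_id = var.deployment_id

  lifecycle {
    # Hypothetical policy: every attached memory store must be read-only.
    # A null access value fails the check, matching the read_write default.
    postcondition {
      condition = alltrue([
        for r in (self.resources == null ? [] : self.resources) :
        r.memory_store.access == "read_only" if r.memory_store != null
      ])
      error_message = "All memory stores on this deployment must be mounted read_only."
    }
  }
}
```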



<a id="nestedatt--schedule"></a>
### Nested Schema for `schedule`

Read-Only:

- `cron` (Attributes) (see [below for nested schema](#nestedatt--schedule--cron))

<a id="nestedatt--schedule--cron"></a>
### Nested Schema for `schedule.cron`

Read-Only:

- `expression` (String) 5-field POSIX cron expression: minute hour day-of-month month day-of-week (e.g., "0 9 * * 1-5" for weekdays at 9am). Day-of-week is 0-7, where 0 and 7 both mean Sunday. Extended cron syntax (seconds or year fields, and the special characters `L`, `W`, `#`, and `?`) is not supported, nor are predefined shortcuts such as `@daily`.
- `last_run_at` (String) Time the most recent scheduled run actually started. Null until one completes; preserved after the deployment is archived. Manual runs do not update this.
- `timezone` (String) IANA timezone identifier (e.g., "America/Los_Angeles", "UTC").
- `upcoming_runs_at` (List of String) Up to 5 timestamps of upcoming cron occurrences. Non-empty for active and paused deployments (for a paused deployment, it reflects what the schedule would do if unpaused); empty once the deployment is archived (`archived_at` set). Each run is offset by a small per-schedule jitter, so it starts at or shortly after its listed time.
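
Since paused deployments still list upcoming runs, whether those runs will actually happen depends on `status` as well. A minimal sketch; the variable, the `scheduled` label, and the output name are hypothetical.

```terraform
# Hypothetical input: the ID of an existing deployment.
variable "deployment_id" {
  type = string
}

data "anthropic_beta_deployment" "scheduled" {
  deployment_id = var.deployment_id
}

# null when paused or when manual-only (schedule is null); an empty list when archived.
output "upcoming_runs" {
  value = (
    data.anthropic_beta_deployment.scheduled.status == "active"
    ? try(data.anthropic_beta_deployment.scheduled.schedule.cron.upcoming_runs_at, null)
    : null
  )
}
```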
