---
# generated by https://github.com/hashicorp/terraform-plugin-docs
page_title: "anthropic_beta_deployments Data Source - Anthropic"
subcategory: ""
description: |-
  Lists deployments, optionally filtered by agent, status, or creation time.
---

# anthropic_beta_deployments (Data Source)

Lists deployments, optionally filtered by agent, status, or creation time.

<!-- schema generated by tfplugindocs -->
## Schema

### Optional

- `agent_id` (String) Filter by agent ID.
- `betas` (List of String) Values to send in the `anthropic-beta` header, in addition to `managed-agents-2026-04-01` (always sent) and the provider's `betas`.
- `created_at_gte` (String) Return deployments created at or after this time (inclusive).
- `created_at_lte` (String) Return deployments created at or before this time (inclusive).
- `include_archived` (Boolean) When `true`, includes archived deployments. Defaults to `false`, which excludes them.
- `max_items` (Number) Maximum number of items to fetch. If unset or 0, all items are fetched.
- `status` (String) Filter by status: `active` or `paused`. Omit for both. To include archived deployments, use `include_archived` instead; the two cannot be combined.
Available values: "active", "paused".
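
As a minimal sketch of how these filters combine, the configuration below runs two queries: one filtered by `status`, and one that uses `include_archived` and therefore leaves `status` unset. It assumes the provider is configured elsewhere. The `agent_id` variable, the data source labels, and the literal values are hypothetical.

```terraform
# Assumes the provider is configured elsewhere in the module.

# Hypothetical input holding the agent to filter by.
variable "agent_id" {
  type = string
}

# Active deployments of one agent, capped at 50 items (hypothetical label and values).
data "anthropic_beta_deployments" "active" {
  agent_id  = var.agent_id
  status    = "active"
  max_items = 50
}

# All deployments of the same agent, including archived ones.
# `status` is omitted because it cannot be combined with `include_archived`.
data "anthropic_beta_deployments" "with_archived" {
  agent_id         = var.agent_id
  include_archived = true
}
```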

### Read-Only

- `items` (Attributes List) The deployments returned by the data source. (see [below for nested schema](#nestedatt--items))

<a id="nestedatt--items"></a>
### Nested Schema for `items`

Read-Only:

- `agent` (Attributes) Reference to the agent this deployment runs, resolved to a concrete version. (see [below for nested schema](#nestedatt--items--agent))
- `archived_at` (String) Time the deployment was archived. Null if not archived.
- `async_tools` (Attributes) Whether the agent can keep working and respond to messages while its tool calls run. Applies to each session created from this deployment. (see [below for nested schema](#nestedatt--items--async_tools))
- `budget` (Attributes) Spending limit applied to each session created from this deployment. Absent when no budget is set. (see [below for nested schema](#nestedatt--items--budget))
- `created_at` (String) Time the deployment was created.
- `description` (String) Description of what the deployment does.
- `environment_id` (String) ID of the `environment` where sessions run.
- `id` (String) Unique identifier for this deployment.
- `initial_events` (Attributes List) Events sent to each session immediately after creation. (see [below for nested schema](#nestedatt--items--initial_events))
- `metadata` (Map of String) Arbitrary key-value metadata. Maximum 16 pairs.
- `name` (String) Human-readable name.
- `paused_reason` (Attributes) Why the deployment is `paused`. Non-null exactly when `status` is `paused`; null otherwise. (see [below for nested schema](#nestedatt--items--paused_reason))
- `resources` (Attributes List) Resources attached to sessions created from this deployment. Mirrors the configured input, without write-only credentials. (see [below for nested schema](#nestedatt--items--resources))
- `schedule` (Attributes) Recurring cron schedule. When set, the deployment runs on this schedule; null means it runs only when triggered manually. The `cron` variant includes computed timestamps (upcoming run times and the last run). (see [below for nested schema](#nestedatt--items--schedule))
- `status` (String) Computed status of the deployment: `active` or `paused`. Archived deployments report `active` with `archived_at` set.
Available values: "active", "paused".
- `updated_at` (String) Time the deployment was last updated.
- `vault_ids` (List of String) Vault IDs supplying stored credentials for sessions created from this deployment.
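
Because archived deployments report `active`, checking `status` alone does not identify the deployments that are still live. The sketch below shows one way to separate them using `archived_at`. It assumes a configured provider; the data source label and output names are hypothetical.

```terraform
# Assumes the provider is configured elsewhere; label and output names are hypothetical.
data "anthropic_beta_deployments" "inventory" {
  include_archived = true
}

output "live_deployment_ids" {
  # Active and not archived.
  value = [
    for d in data.anthropic_beta_deployments.inventory.items : d.id
    if d.status == "active" && d.archived_at == null
  ]
}

output "archived_at_by_deployment" {
  # Maps each archived deployment's ID to the time it was archived.
  value = {
    for d in data.anthropic_beta_deployments.inventory.items : d.id => d.archived_at
    if d.archived_at != null
  }
}
```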

<a id="nestedatt--items--agent"></a>
### Nested Schema for `items.agent`

Read-Only:

- `id` (String) ID of the agent.
- `version` (Number) Concrete agent version the deployment runs.
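
Since the agent reference resolves to a concrete version, it can show which version each deployment runs. A minimal sketch, assuming a configured provider; the names and the `<id>@<version>` string format are hypothetical.

```terraform
# Assumes the provider is configured elsewhere; names are hypothetical.
data "anthropic_beta_deployments" "agents" {}

output "agent_version_by_deployment" {
  # "<id>@<version>" is an illustrative format, not an API convention.
  value = {
    for d in data.anthropic_beta_deployments.agents.items :
    d.id => "${d.agent.id}@${d.agent.version}"
  }
}
```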


<a id="nestedatt--items--async_tools"></a>
### Nested Schema for `items.async_tools`

Read-Only:

- `disabled` (Attributes) (see [below for nested schema](#nestedatt--items--async_tools--disabled))
- `enabled` (Attributes) (see [below for nested schema](#nestedatt--items--async_tools--enabled))
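
Neither variant lists any attributes, so the setting appears to be expressed by which one is present. The sketch below turns it into a boolean, assuming that the selected variant is non-null and the other is null, which this page does not state explicitly. The provider configuration is assumed and the names are hypothetical.

```terraform
# Assumes the provider is configured elsewhere; names are hypothetical.
data "anthropic_beta_deployments" "async" {}

output "async_tools_enabled" {
  # Assumption: `enabled` is non-null only when it is the selected variant.
  # try() also covers the case where `async_tools` itself is null.
  value = {
    for d in data.anthropic_beta_deployments.async.items :
    d.id => try(d.async_tools.enabled, null) != null
  }
}
```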

<a id="nestedatt--items--async_tools--disabled"></a>
### Nested Schema for `items.async_tools.disabled`


<a id="nestedatt--items--async_tools--enabled"></a>
### Nested Schema for `items.async_tools.enabled`



<a id="nestedatt--items--budget"></a>
### Nested Schema for `items.budget`

Read-Only:

- `limit` (Attributes) (see [below for nested schema](#nestedatt--items--budget--limit))

<a id="nestedatt--items--budget--limit"></a>
### Nested Schema for `items.budget.limit`

Read-Only:

- `max_list_cost` (Attributes) Maximum list cost the session may accrue. List price is used regardless of any negotiated discount, so the cap triggers at or before the point where the actual charge reaches this amount. (see [below for nested schema](#nestedatt--items--budget--limit--max_list_cost))

<a id="nestedatt--items--budget--limit--max_list_cost"></a>
### Nested Schema for `items.budget.limit.max_list_cost`

Read-Only:

- `amount` (String) Amount in minor units of the currency, as an integer decimal string with no leading zeros: "2500" is $25.00 and "50" is fifty cents. The value is a string rather than a number so that floating-point rounding is never applied.
- `currency` (String) Uppercase ISO 4217 currency code. `USD` is currently the only supported currency; the accepted set is closed and grows only when a new currency is priced.
Available values: "USD".
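
To display the cap in major units, the string can be converted and divided by 100, as in this minimal sketch. The divisor assumes a currency with two decimal places, which holds for `USD`. The provider configuration is assumed and the names are hypothetical.

```terraform
# Assumes the provider is configured elsewhere; names are hypothetical.
data "anthropic_beta_deployments" "budgets" {}

output "budget_cap_by_deployment" {
  value = {
    for d in data.anthropic_beta_deployments.budgets.items :
    # Assumption: 100 minor units per major unit (true for USD).
    d.id => format(
      "%.2f %s",
      tonumber(d.budget.limit.max_list_cost.amount) / 100,
      d.budget.limit.max_list_cost.currency,
    )
    # Skip deployments that have no budget.
    if try(d.budget.limit.max_list_cost.amount, null) != null
  }
}
```

The conversion is only for display; pass the original `amount` string along when the exact value matters.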




<a id="nestedatt--items--initial_events"></a>
### Nested Schema for `items.initial_events`

Read-Only:

- `system_message` (Attributes) (see [below for nested schema](#nestedatt--items--initial_events--system_message))
- `user_define_outcome` (Attributes) (see [below for nested schema](#nestedatt--items--initial_events--user_define_outcome))
- `user_message` (Attributes) (see [below for nested schema](#nestedatt--items--initial_events--user_message))

<a id="nestedatt--items--initial_events--system_message"></a>
### Nested Schema for `items.initial_events.system_message`

Read-Only:

- `content` (Attributes List) System content blocks to append. Text-only. (see [below for nested schema](#nestedatt--items--initial_events--system_message--content))

<a id="nestedatt--items--initial_events--system_message--content"></a>
### Nested Schema for `items.initial_events.system_message.content`

Read-Only:

- `text` (Attributes) (see [below for nested schema](#nestedatt--items--initial_events--system_message--content--text))

<a id="nestedatt--items--initial_events--system_message--content--text"></a>
### Nested Schema for `items.initial_events.system_message.content.text`

Read-Only:

- `text` (String) The text content.




<a id="nestedatt--items--initial_events--user_define_outcome"></a>
### Nested Schema for `items.initial_events.user_define_outcome`

Read-Only:

- `description` (String) What the agent should produce. This is the task specification.
- `max_iterations` (Number) Maximum number of evaluation and revision cycles before giving up. Defaults to 3; the maximum is 20.
- `rubric` (Attributes) How to grade the outcome, given as inline text or a file reference. (see [below for nested schema](#nestedatt--items--initial_events--user_define_outcome--rubric))
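
The sketch below collects the outcome events of each deployment. The provider configuration is assumed, and the output name and object keys are hypothetical.

```terraform
# Assumes the provider is configured elsewhere; names and keys are hypothetical.
data "anthropic_beta_deployments" "outcomes" {}

output "outcomes_by_deployment" {
  value = {
    for d in data.anthropic_beta_deployments.outcomes.items : d.id => [
      for e in d.initial_events : {
        task       = e.user_define_outcome.description
        iterations = e.user_define_outcome.max_iterations
        # Null when the rubric is not a file reference.
        rubric_file_id = try(e.user_define_outcome.rubric.file.file_id, null)
      }
      # Keep only events that carry an outcome description.
      if try(e.user_define_outcome.description, null) != null
    ]
    if d.initial_events != null
  }
}
```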

<a id="nestedatt--items--initial_events--user_define_outcome--rubric"></a>
### Nested Schema for `items.initial_events.user_define_outcome.rubric`

Read-Only:

- `file` (Attributes) (see [below for nested schema](#nestedatt--items--initial_events--user_define_outcome--rubric--file))
- `text` (Attributes) (see [below for nested schema](#nestedatt--items--initial_events--user_define_outcome--rubric--text))

<a id="nestedatt--items--initial_events--user_define_outcome--rubric--file"></a>
### Nested Schema for `items.initial_events.user_define_outcome.rubric.file`

Read-Only:

- `file_id` (String) ID of the rubric file.


<a id="nestedatt--items--initial_events--user_define_outcome--rubric--text"></a>
### Nested Schema for `items.initial_events.user_define_outcome.rubric.text`

Read-Only:

- `content` (String) Rubric content, in plain text or Markdown. The grader treats it as freeform text.




<a id="nestedatt--items--initial_events--user_message"></a>
### Nested Schema for `items.initial_events.user_message`

Read-Only:

- `content` (Attributes List) Array of content blocks for the user message. (see [below for nested schema](#nestedatt--items--initial_events--user_message--content))

<a id="nestedatt--items--initial_events--user_message--content"></a>
### Nested Schema for `items.initial_events.user_message.content`

Read-Only:

- `document` (Attributes) (see [below for nested schema](#nestedatt--items--initial_events--user_message--content--document))
- `image` (Attributes) (see [below for nested schema](#nestedatt--items--initial_events--user_message--content--image))
- `text` (Attributes) (see [below for nested schema](#nestedatt--items--initial_events--user_message--content--text))
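
Reading message text means walking two nested lists: the events and their content blocks. A minimal sketch that keeps only the text blocks. The provider configuration is assumed and the names are hypothetical.

```terraform
# Assumes the provider is configured elsewhere; names are hypothetical.
data "anthropic_beta_deployments" "messages" {}

output "initial_user_text_by_deployment" {
  value = {
    for d in data.anthropic_beta_deployments.messages.items : d.id => flatten([
      for e in d.initial_events : [
        # Keep text blocks; document and image blocks are skipped.
        for c in e.user_message.content : c.text.text if try(c.text.text, null) != null
      ]
      # Keep only events that carry user message content.
      if try(e.user_message.content, null) != null
    ])
    if d.initial_events != null
  }
}
```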

<a id="nestedatt--items--initial_events--user_message--content--document"></a>
### Nested Schema for `items.initial_events.user_message.content.document`

Read-Only:

- `context` (String) Additional context about the document for the model.
- `source` (Attributes) The source of the document data. (see [below for nested schema](#nestedatt--items--initial_events--user_message--content--document--source))
- `title` (String) The title of the document.

<a id="nestedatt--items--initial_events--user_message--content--document--source"></a>
### Nested Schema for `items.initial_events.user_message.content.document.source`

Read-Only:

- `base64` (Attributes) (see [below for nested schema](#nestedatt--items--initial_events--user_message--content--document--source--base64))
- `file` (Attributes) (see [below for nested schema](#nestedatt--items--initial_events--user_message--content--document--source--file))
- `text` (Attributes) (see [below for nested schema](#nestedatt--items--initial_events--user_message--content--document--source--text))
- `url` (Attributes) (see [below for nested schema](#nestedatt--items--initial_events--user_message--content--document--source--url))

<a id="nestedatt--items--initial_events--user_message--content--document--source--base64"></a>
### Nested Schema for `items.initial_events.user_message.content.document.source.base64`

Read-Only:

- `data` (String) Base64-encoded document data.
- `media_type` (String) MIME type of the document (e.g., "application/pdf").


<a id="nestedatt--items--initial_events--user_message--content--document--source--file"></a>
### Nested Schema for `items.initial_events.user_message.content.document.source.file`

Read-Only:

- `file_id` (String) ID of a previously uploaded file.


<a id="nestedatt--items--initial_events--user_message--content--document--source--text"></a>
### Nested Schema for `items.initial_events.user_message.content.document.source.text`

Read-Only:

- `data` (String) The plain text content.


<a id="nestedatt--items--initial_events--user_message--content--document--source--url"></a>
### Nested Schema for `items.initial_events.user_message.content.document.source.url`

Read-Only:

- `url` (String) URL of the document to fetch.




<a id="nestedatt--items--initial_events--user_message--content--image"></a>
### Nested Schema for `items.initial_events.user_message.content.image`

Read-Only:

- `source` (Attributes) The source of the image data. (see [below for nested schema](#nestedatt--items--initial_events--user_message--content--image--source))

<a id="nestedatt--items--initial_events--user_message--content--image--source"></a>
### Nested Schema for `items.initial_events.user_message.content.image.source`

Read-Only:

- `base64` (Attributes) (see [below for nested schema](#nestedatt--items--initial_events--user_message--content--image--source--base64))
- `file` (Attributes) (see [below for nested schema](#nestedatt--items--initial_events--user_message--content--image--source--file))
- `url` (Attributes) (see [below for nested schema](#nestedatt--items--initial_events--user_message--content--image--source--url))

<a id="nestedatt--items--initial_events--user_message--content--image--source--base64"></a>
### Nested Schema for `items.initial_events.user_message.content.image.source.base64`

Read-Only:

- `data` (String) Base64-encoded image data.
- `media_type` (String) MIME type of the image (e.g., "image/png", "image/jpeg", "image/gif", "image/webp").


<a id="nestedatt--items--initial_events--user_message--content--image--source--file"></a>
### Nested Schema for `items.initial_events.user_message.content.image.source.file`

Read-Only:

- `file_id` (String) ID of a previously uploaded file.


<a id="nestedatt--items--initial_events--user_message--content--image--source--url"></a>
### Nested Schema for `items.initial_events.user_message.content.image.source.url`

Read-Only:

- `url` (String) URL of the image to fetch.




<a id="nestedatt--items--initial_events--user_message--content--text"></a>
### Nested Schema for `items.initial_events.user_message.content.text`

Read-Only:

- `text` (String) The text content.





<a id="nestedatt--items--paused_reason"></a>
### Nested Schema for `items.paused_reason`

Read-Only:

- `error` (Attributes) (see [below for nested schema](#nestedatt--items--paused_reason--error))
- `manual` (Attributes) (see [below for nested schema](#nestedatt--items--paused_reason--manual))

<a id="nestedatt--items--paused_reason--error"></a>
### Nested Schema for `items.paused_reason.error`

Read-Only:

- `error` (Attributes) The failed run's error. (see [below for nested schema](#nestedatt--items--paused_reason--error--error))

<a id="nestedatt--items--paused_reason--error--error"></a>
### Nested Schema for `items.paused_reason.error.error`

Read-Only:

- `agent_archived_error` (Attributes) (see [below for nested schema](#nestedatt--items--paused_reason--error--error--agent_archived_error))
- `environment_archived_error` (Attributes) (see [below for nested schema](#nestedatt--items--paused_reason--error--error--environment_archived_error))
- `environment_not_found_error` (Attributes) (see [below for nested schema](#nestedatt--items--paused_reason--error--error--environment_not_found_error))
- `file_not_found_error` (Attributes) (see [below for nested schema](#nestedatt--items--paused_reason--error--error--file_not_found_error))
- `mcp_egress_blocked_error` (Attributes) (see [below for nested schema](#nestedatt--items--paused_reason--error--error--mcp_egress_blocked_error))
- `memory_store_archived_error` (Attributes) (see [below for nested schema](#nestedatt--items--paused_reason--error--error--memory_store_archived_error))
- `organization_disabled_error` (Attributes) (see [below for nested schema](#nestedatt--items--paused_reason--error--error--organization_disabled_error))
- `self_hosted_resources_unsupported_error` (Attributes) (see [below for nested schema](#nestedatt--items--paused_reason--error--error--self_hosted_resources_unsupported_error))
- `session_resource_not_found_error` (Attributes) (see [below for nested schema](#nestedatt--items--paused_reason--error--error--session_resource_not_found_error))
- `skill_not_found_error` (Attributes) (see [below for nested schema](#nestedatt--items--paused_reason--error--error--skill_not_found_error))
- `unknown_error` (Attributes) (see [below for nested schema](#nestedatt--items--paused_reason--error--error--unknown_error))
- `vault_archived_error` (Attributes) (see [below for nested schema](#nestedatt--items--paused_reason--error--error--vault_archived_error))
- `vault_not_found_error` (Attributes) (see [below for nested schema](#nestedatt--items--paused_reason--error--error--vault_not_found_error))
- `workspace_archived_error` (Attributes) (see [below for nested schema](#nestedatt--items--paused_reason--error--error--workspace_archived_error))
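
None of these error variants lists any attributes, so the variant name appears to be the information. One way to recover it is to iterate over the object and keep the name of the non-null attribute. This sketch assumes that at most one variant is non-null and that Terraform is recent enough to provide `one()`. The provider configuration is assumed and the names are hypothetical.

```terraform
# Assumes the provider is configured elsewhere; names are hypothetical.
data "anthropic_beta_deployments" "paused" {
  status = "paused"
}

output "pause_error_by_deployment" {
  value = {
    for d in data.anthropic_beta_deployments.paused.items : d.id => one([
      # Assumption: at most one error variant is non-null.
      for name, variant in d.paused_reason.error.error : name if variant != null
    ])
    # Skip deployments with no error, such as manually paused ones.
    if try(d.paused_reason.error.error, null) != null
  }
}
```

`one()` fails if the list holds more than one element, so a broken assumption surfaces as an error instead of a silently wrong value.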

<a id="nestedatt--items--paused_reason--error--error--agent_archived_error"></a>
### Nested Schema for `items.paused_reason.error.error.agent_archived_error`


<a id="nestedatt--items--paused_reason--error--error--environment_archived_error"></a>
### Nested Schema for `items.paused_reason.error.error.environment_archived_error`


<a id="nestedatt--items--paused_reason--error--error--environment_not_found_error"></a>
### Nested Schema for `items.paused_reason.error.error.environment_not_found_error`


<a id="nestedatt--items--paused_reason--error--error--file_not_found_error"></a>
### Nested Schema for `items.paused_reason.error.error.file_not_found_error`


<a id="nestedatt--items--paused_reason--error--error--mcp_egress_blocked_error"></a>
### Nested Schema for `items.paused_reason.error.error.mcp_egress_blocked_error`


<a id="nestedatt--items--paused_reason--error--error--memory_store_archived_error"></a>
### Nested Schema for `items.paused_reason.error.error.memory_store_archived_error`


<a id="nestedatt--items--paused_reason--error--error--organization_disabled_error"></a>
### Nested Schema for `items.paused_reason.error.error.organization_disabled_error`


<a id="nestedatt--items--paused_reason--error--error--self_hosted_resources_unsupported_error"></a>
### Nested Schema for `items.paused_reason.error.error.self_hosted_resources_unsupported_error`


<a id="nestedatt--items--paused_reason--error--error--session_resource_not_found_error"></a>
### Nested Schema for `items.paused_reason.error.error.session_resource_not_found_error`


<a id="nestedatt--items--paused_reason--error--error--skill_not_found_error"></a>
### Nested Schema for `items.paused_reason.error.error.skill_not_found_error`


<a id="nestedatt--items--paused_reason--error--error--unknown_error"></a>
### Nested Schema for `items.paused_reason.error.error.unknown_error`


<a id="nestedatt--items--paused_reason--error--error--vault_archived_error"></a>
### Nested Schema for `items.paused_reason.error.error.vault_archived_error`


<a id="nestedatt--items--paused_reason--error--error--vault_not_found_error"></a>
### Nested Schema for `items.paused_reason.error.error.vault_not_found_error`


<a id="nestedatt--items--paused_reason--error--error--workspace_archived_error"></a>
### Nested Schema for `items.paused_reason.error.error.workspace_archived_error`




<a id="nestedatt--items--paused_reason--manual"></a>
### Nested Schema for `items.paused_reason.manual`



<a id="nestedatt--items--resources"></a>
### Nested Schema for `items.resources`

Read-Only:

- `file` (Attributes) (see [below for nested schema](#nestedatt--items--resources--file))
- `github_repository` (Attributes) (see [below for nested schema](#nestedatt--items--resources--github_repository))
- `memory_store` (Attributes) (see [below for nested schema](#nestedatt--items--resources--memory_store))

<a id="nestedatt--items--resources--file"></a>
### Nested Schema for `items.resources.file`

Read-Only:

- `file_id` (String) ID of a previously uploaded file.
- `mount_path` (String) Mount path in the container. Defaults to `/mnt/session/uploads/<file_id>`.


<a id="nestedatt--items--resources--github_repository"></a>
### Nested Schema for `items.resources.github_repository`

Read-Only:

- `checkout` (Attributes) Branch or commit to check out. Defaults to the repository's default branch. (see [below for nested schema](#nestedatt--items--resources--github_repository--checkout))
- `mount_path` (String) Mount path in the container. Defaults to `/workspace/<repo-name>`.
- `url` (String) GitHub URL of the repository.
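
The following sketch lists the repositories each deployment mounts, along with the branch name or commit SHA. The provider configuration is assumed, and the output name and object keys are hypothetical.

```terraform
# Assumes the provider is configured elsewhere; names and keys are hypothetical.
data "anthropic_beta_deployments" "repos" {}

output "repositories_by_deployment" {
  value = {
    for d in data.anthropic_beta_deployments.repos.items : d.id => [
      for r in d.resources : {
        url        = r.github_repository.url
        mount_path = r.github_repository.mount_path
        # Branch name, else commit SHA, else null.
        ref = try(
          coalesce(
            try(r.github_repository.checkout.branch.name, null),
            try(r.github_repository.checkout.commit.sha, null),
          ),
          null,
        )
      }
      # Keep only resources that carry a repository URL.
      if try(r.github_repository.url, null) != null
    ]
    if d.resources != null
  }
}
```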

<a id="nestedatt--items--resources--github_repository--checkout"></a>
### Nested Schema for `items.resources.github_repository.checkout`

Read-Only:

- `branch` (Attributes) (see [below for nested schema](#nestedatt--items--resources--github_repository--checkout--branch))
- `commit` (Attributes) (see [below for nested schema](#nestedatt--items--resources--github_repository--checkout--commit))

<a id="nestedatt--items--resources--github_repository--checkout--branch"></a>
### Nested Schema for `items.resources.github_repository.checkout.branch`

Read-Only:

- `name` (String) Branch name to check out.


<a id="nestedatt--items--resources--github_repository--checkout--commit"></a>
### Nested Schema for `items.resources.github_repository.checkout.commit`

Read-Only:

- `sha` (String) Full commit SHA to check out.




<a id="nestedatt--items--resources--memory_store"></a>
### Nested Schema for `items.resources.memory_store`

Read-Only:

- `access` (String) Access mode for the mounted store. Defaults to `read_write`. `read_only` mounts the store as a read-only filesystem.
Available values: "read_write", "read_only".
- `instructions` (String) Per-attachment guidance for the agent on how to use this store. Rendered into the memory section of the system prompt. Maximum 4096 characters.
- `memory_store_id` (String) The memory store ID (`memstore_...`). Must belong to the caller's organization and workspace.
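
Since `access` defaults to `read_write`, an audit of writable stores can treat anything other than `read_only` as writable. A minimal sketch; the provider configuration is assumed and the names are hypothetical.

```terraform
# Assumes the provider is configured elsewhere; names are hypothetical.
data "anthropic_beta_deployments" "memory" {}

output "writable_memory_stores_by_deployment" {
  value = {
    for d in data.anthropic_beta_deployments.memory.items : d.id => [
      for r in d.resources : r.memory_store.memory_store_id
      # A null `access` counts as writable, matching the `read_write` default.
      # Keep only resources that carry a memory store ID.
      if try(r.memory_store.memory_store_id, null) != null && try(r.memory_store.access, null) != "read_only"
    ]
    if d.resources != null
  }
}
```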



<a id="nestedatt--items--schedule"></a>
### Nested Schema for `items.schedule`

Read-Only:

- `cron` (Attributes) (see [below for nested schema](#nestedatt--items--schedule--cron))

<a id="nestedatt--items--schedule--cron"></a>
### Nested Schema for `items.schedule.cron`

Read-Only:

- `expression` (String) 5-field POSIX cron expression: minute hour day-of-month month day-of-week (e.g., "0 9 * * 1-5" for weekdays at 9am). Day-of-week is 0-7 where 0 and 7 both mean Sunday. Extended cron syntax - seconds or year fields, and the special characters L, W, #, and ? - is not supported, nor are predefined shortcuts (@daily).
- `last_run_at` (String) Time the most recent scheduled run actually started. Null until one completes; preserved after the deployment is archived. Manual runs do not update this.
- `timezone` (String) IANA timezone identifier (e.g., "America/Los_Angeles", "UTC").
- `upcoming_runs_at` (List of String) Up to 5 timestamps of upcoming cron occurrences. Non-empty for active and paused deployments (for a paused deployment, it reflects what the schedule would do if unpaused); empty once the deployment is archived (`archived_at` set). Each run is offset by a small per-schedule jitter, so it starts at or shortly after its listed time.
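
Paused deployments also list upcoming times, so a report of runs that will actually happen should filter on `status`. The sketch below does this and takes the first entry as the next run, assuming the list is in chronological order, which this page does not state. The provider configuration is assumed, and the output name and object keys are hypothetical.

```terraform
# Assumes the provider is configured elsewhere; names and keys are hypothetical.
data "anthropic_beta_deployments" "scheduled" {
  # Excludes paused deployments; archived ones are excluded by default.
  status = "active"
}

output "next_run_by_deployment" {
  value = {
    for d in data.anthropic_beta_deployments.scheduled.items : d.id => {
      expression = d.schedule.cron.expression
      timezone   = d.schedule.cron.timezone
      # Assumption: the list is sorted earliest first. Null if the list is empty.
      next_run = try(d.schedule.cron.upcoming_runs_at[0], null)
    }
    # Skip manual-only deployments, whose `schedule` is null.
    if try(d.schedule.cron, null) != null
  }
}
```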
