---
# generated by https://github.com/hashicorp/terraform-plugin-docs
page_title: "anthropic_beta_effective_spend_limits Data Source - Anthropic"
subcategory: ""
description: |-
  
---

# anthropic_beta_effective_spend_limits (Data Source)





<!-- schema generated by tfplugindocs -->
## Schema

### Optional

- `max_items` (Number) Maximum number of items to fetch. If unset or 0, all items are fetched.
- `period` (List of String) Restrict the report to these limit periods. Omit to return one row for each period in which a member resolves a spend limit. An empty list matches nothing.
- `user_ids` (List of String) Restrict the report to these members, by tagged user ID (`user_...`). At most 100 entries. An empty list matches nothing.
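
A minimal sketch of the optional filters, assuming the provider is already configured. The `member_ids` variable and the `filtered` label are hypothetical. The `"monthly"` filter value assumes that `period` accepts the same values as `items.period`.

```terraform
# Hypothetical input: tagged user IDs (user_...) to report on.
variable "member_ids" {
  type = list(string)
  # null leaves user_ids unset; an empty list would match nothing.
  default = null

  validation {
    condition     = var.member_ids == null ? true : length(var.member_ids) <= 100
    error_message = "member_ids accepts at most 100 entries."
  }
}

data "anthropic_beta_effective_spend_limits" "filtered" {
  # Assumption: the filter takes the same values as items.period.
  period   = ["monthly"]
  user_ids = var.member_ids

  # Fetch at most 500 items; omit or set to 0 to fetch all items.
  max_items = 500
}
```

The variable defaults to `null` rather than `[]` because Terraform treats a `null` argument as omitted, while an empty list is a filter that matches no members.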

### Read-Only

- `items` (Attributes List) The items returned by the data source. (see [below for nested schema](#nestedatt--items))

<a id="nestedatt--items"></a>
### Nested Schema for `items`

Read-Only:

- `actor` (Attributes) (see [below for nested schema](#nestedatt--items--actor))
- `amount` (String) Effective limit amount as a non-negative integer decimal string in the minor unit of `currency` (cents for USD). `null` means no limit applies for this row's `period`. Each period resolves independently, so another period may still cap this member.
- `auto_raise` (Attributes) The `auto_raise` of the limit identified by `spend_limit_id`. It is `null` unless `source` is the member's own per-user limit (type `user`) and that limit has an automatic raise. (see [below for nested schema](#nestedatt--items--auto_raise))
- `currency` (String) ISO 4217 code of the organization's billing currency; the unit for `amount` and `period_to_date_spend`.
- `period` (String) Period for which this row's effective limit and spend are reported. Available values: "daily", "monthly", "weekly".
- `period_to_date_spend` (String) The member's spend so far in the current period, as a non-negative decimal string in the minor unit of `currency` (cents for USD). Because metered usage is not rounded to whole cents, the value may carry fractional minor units up to three decimal places (e.g. `"12050.5"`). Reads as `"0"` when the spend reading is temporarily unavailable.
- `scope` (Attributes) (see [below for nested schema](#nestedatt--items--scope))
- `source` (Attributes) (see [below for nested schema](#nestedatt--items--source))
- `spend_limit_id` (String)
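
Both `amount` and `period_to_date_spend` are strings in minor units, so they need converting before any arithmetic. A rough sketch that computes the remaining budget per row; the `minor_units_per_major` variable, the `budgets` label, and the output name are hypothetical, and the default of 100 assumes a currency such as USD.

```terraform
# Hypothetical input: 100 cents per dollar for USD; other currencies may differ.
variable "minor_units_per_major" {
  type    = number
  default = 100
}

data "anthropic_beta_effective_spend_limits" "budgets" {}

output "remaining_budgets" {
  value = [
    for item in data.anthropic_beta_effective_spend_limits.budgets.items : {
      spend_limit_id = item.spend_limit_id
      period         = item.period
      currency       = item.currency

      # Spend so far, converted from minor to major units.
      spent = tonumber(item.period_to_date_spend) / var.minor_units_per_major

      # A null amount means no limit for this period, so nothing is subtracted.
      remaining = item.amount == null ? null : (
        (tonumber(item.amount) - tonumber(item.period_to_date_spend)) / var.minor_units_per_major
      )
    }
  ]
}
```

With the USD divisor, a `period_to_date_spend` of `"12050.5"` corresponds to 120.505 USD. A `"0"` caused by an unavailable spend reading looks the same as real zero spend, so `remaining` can overstate the headroom in that case.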

<a id="nestedatt--items--actor"></a>
### Nested Schema for `items.actor`

Read-Only:

- `scoped_api_key_actor` (Attributes) (see [below for nested schema](#nestedatt--items--actor--scoped_api_key_actor))
- `user_actor` (Attributes) Variant for actor type `user_actor`. (see [below for nested schema](#nestedatt--items--actor--user_actor))

<a id="nestedatt--items--actor--scoped_api_key_actor"></a>
### Nested Schema for `items.actor.scoped_api_key_actor`

Read-Only:

- `scoped_api_key_id` (String)


<a id="nestedatt--items--actor--user_actor"></a>
### Nested Schema for `items.actor.user_actor`

Read-Only:

- `deleted` (Boolean) `true` only when the underlying account has been deleted.
- `email_address` (String) The user's email address. `null` when the account is unavailable or has been deleted.
- `name` (String) The user's current display name. `null` when the account is unavailable, has been deleted, or has no name set.
- `user_id` (String) Tagged ID of the user.
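
Since `name` and `email_address` can both be `null`, a display label needs a fallback chain. One possible sketch; the `actors` label and the output name are hypothetical.

```terraform
data "anthropic_beta_effective_spend_limits" "actors" {}

output "actor_labels" {
  # Labels may contain names and email addresses.
  sensitive = true

  value = [
    for item in data.anthropic_beta_effective_spend_limits.actors.items :
    # try() moves to the next argument when an expression fails.
    try(
      coalesce(
        item.actor.user_actor.name,
        item.actor.user_actor.email_address,
        item.actor.user_actor.user_id,
      ),
      item.actor.scoped_api_key_actor.scoped_api_key_id,
      "unknown",
    )
  ]
}
```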



<a id="nestedatt--items--auto_raise"></a>
### Nested Schema for `items.auto_raise`

Read-Only:

- `expires_at` (String) RFC 3339 datetime at which the raise expires, which is the start of the limit's next period. The limit keeps the raised amount until Anthropic reverts it some time later, so this timestamp can be in the past.
- `reverts_to` (Attributes) What the revert does: either restore the member's earlier per-user amount, or remove this limit so that an inherited one applies again. (see [below for nested schema](#nestedatt--items--auto_raise--reverts_to))
- `spend_limit_increase_request_id` (String) Tagged ID (`slir_...`) of the spend-limit increase request whose automatic approval set this limit.
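
Because a raise can still be in effect after `expires_at`, it can help to flag raises that are awaiting their revert. A minimal sketch, assuming Terraform 1.5 or later for `plantimestamp()`; the `raises` label, the `awaiting_revert` field, and the output name are hypothetical.

```terraform
data "anthropic_beta_effective_spend_limits" "raises" {}

output "automatic_raises" {
  value = [
    for item in data.anthropic_beta_effective_spend_limits.raises.items : {
      request_id = item.auto_raise.spend_limit_increase_request_id
      expires_at = item.auto_raise.expires_at

      # timecmp returns -1 when expires_at is before the plan time.
      # plantimestamp() assumes Terraform 1.5 or later.
      awaiting_revert = timecmp(item.auto_raise.expires_at, plantimestamp()) < 0
    }
    # Skip rows without an automatic raise.
    if item.auto_raise != null
  ]
}
```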

<a id="nestedatt--items--auto_raise--reverts_to"></a>
### Nested Schema for `items.auto_raise.reverts_to`

Read-Only:

- `amount` (Attributes) Variant in which the revert restores the member's earlier per-user amount. (see [below for nested schema](#nestedatt--items--auto_raise--reverts_to--amount))
- `inherited` (Attributes) Variant in which the revert removes this limit so that an inherited one applies again. (see [below for nested schema](#nestedatt--items--auto_raise--reverts_to--inherited))

<a id="nestedatt--items--auto_raise--reverts_to--amount"></a>
### Nested Schema for `items.auto_raise.reverts_to.amount`

Read-Only:

- `amount` (String) The per-user limit the member had before the raise, as a non-negative integer decimal string in the minor unit of the limit's `currency`.
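
The earlier limit sits at `reverts_to.amount.amount`, one level below the variant of the same name. A sketch that reports what each raise reverts to; the `reverts` label, the field names, and the output name are hypothetical.

```terraform
data "anthropic_beta_effective_spend_limits" "reverts" {}

output "raise_reverts" {
  value = [
    for item in data.anthropic_beta_effective_spend_limits.reverts.items : {
      spend_limit_id = item.spend_limit_id

      revert_kind = try(item.auto_raise.reverts_to.amount.amount, null) != null ? "amount" : "inherited"

      # Earlier per-user limit in minor units, or null for the inherited case.
      previous_amount = try(tonumber(item.auto_raise.reverts_to.amount.amount), null)
    }
    if item.auto_raise != null
  ]
}
```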


<a id="nestedatt--items--auto_raise--reverts_to--inherited"></a>
### Nested Schema for `items.auto_raise.reverts_to.inherited`




<a id="nestedatt--items--scope"></a>
### Nested Schema for `items.scope`

Read-Only:

- `organization` (Attributes) (see [below for nested schema](#nestedatt--items--scope--organization))
- `organization_service` (Attributes) (see [below for nested schema](#nestedatt--items--scope--organization_service))
- `rbac_group` (Attributes) (see [below for nested schema](#nestedatt--items--scope--rbac_group))
- `seat_tier` (Attributes) (see [below for nested schema](#nestedatt--items--scope--seat_tier))
- `usage_tier` (Attributes) Variant for scope type `usage_tier`. (see [below for nested schema](#nestedatt--items--scope--usage_tier))
- `user` (Attributes) Variant for scope type `user`. (see [below for nested schema](#nestedatt--items--scope--user))
- `workspace` (Attributes) Variant for scope type `workspace`. (see [below for nested schema](#nestedatt--items--scope--workspace))

<a id="nestedatt--items--scope--organization"></a>
### Nested Schema for `items.scope.organization`


<a id="nestedatt--items--scope--organization_service"></a>
### Nested Schema for `items.scope.organization_service`

Read-Only:

- `service` (String)


<a id="nestedatt--items--scope--rbac_group"></a>
### Nested Schema for `items.scope.rbac_group`

Read-Only:

- `rbac_group_id` (String)


<a id="nestedatt--items--scope--seat_tier"></a>
### Nested Schema for `items.scope.seat_tier`

Read-Only:

- `seat_tier` (String)


<a id="nestedatt--items--scope--usage_tier"></a>
### Nested Schema for `items.scope.usage_tier`


<a id="nestedatt--items--scope--user"></a>
### Nested Schema for `items.scope.user`

Read-Only:

- `user_id` (String) Tagged ID of the member the spend limit applies to.


<a id="nestedatt--items--scope--workspace"></a>
### Nested Schema for `items.scope.workspace`

Read-Only:

- `workspace_id` (String) Tagged ID of the workspace the spend limit applies to.
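
Each `scope` variant stores its identifier under a different attribute, and `organization` and `usage_tier` list none. A small sketch that reads whichever identifier is present; the `scopes` label, the `scope_id` field, and the output name are hypothetical.

```terraform
data "anthropic_beta_effective_spend_limits" "scopes" {}

output "scope_ids" {
  value = [
    for item in data.anthropic_beta_effective_spend_limits.scopes.items : {
      spend_limit_id = item.spend_limit_id

      # Falls back to null for organization and usage_tier scopes.
      scope_id = try(
        coalesce(
          try(item.scope.user.user_id, null),
          try(item.scope.workspace.workspace_id, null),
          try(item.scope.rbac_group.rbac_group_id, null),
          try(item.scope.seat_tier.seat_tier, null),
          try(item.scope.organization_service.service, null),
        ),
        null,
      )
    }
  ]
}
```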



<a id="nestedatt--items--source"></a>
### Nested Schema for `items.source`

Read-Only:

- `organization` (Attributes) (see [below for nested schema](#nestedatt--items--source--organization))
- `organization_service` (Attributes) (see [below for nested schema](#nestedatt--items--source--organization_service))
- `rbac_group` (Attributes) (see [below for nested schema](#nestedatt--items--source--rbac_group))
- `seat_tier` (Attributes) (see [below for nested schema](#nestedatt--items--source--seat_tier))
- `usage_tier` (Attributes) Variant for scope type `usage_tier`. (see [below for nested schema](#nestedatt--items--source--usage_tier))
- `user` (Attributes) Variant for scope type `user`. (see [below for nested schema](#nestedatt--items--source--user))
- `workspace` (Attributes) Variant for scope type `workspace`. (see [below for nested schema](#nestedatt--items--source--workspace))

<a id="nestedatt--items--source--organization"></a>
### Nested Schema for `items.source.organization`


<a id="nestedatt--items--source--organization_service"></a>
### Nested Schema for `items.source.organization_service`

Read-Only:

- `service` (String)


<a id="nestedatt--items--source--rbac_group"></a>
### Nested Schema for `items.source.rbac_group`

Read-Only:

- `rbac_group_id` (String)


<a id="nestedatt--items--source--seat_tier"></a>
### Nested Schema for `items.source.seat_tier`

Read-Only:

- `seat_tier` (String)


<a id="nestedatt--items--source--usage_tier"></a>
### Nested Schema for `items.source.usage_tier`


<a id="nestedatt--items--source--user"></a>
### Nested Schema for `items.source.user`

Read-Only:

- `user_id` (String) Tagged ID of the member the spend limit applies to.


<a id="nestedatt--items--source--workspace"></a>
### Nested Schema for `items.source.workspace`

Read-Only:

- `workspace_id` (String) Tagged ID of the workspace the spend limit applies to.
