---
# generated by https://github.com/hashicorp/terraform-plugin-docs
page_title: "anthropic_beta_environment Data Source - Anthropic"
subcategory: ""
description: |-
  Reads an existing environment by ID. Covers both cloud and self-hosted environments.
---

# anthropic_beta_environment (Data Source)

Reads an existing environment by ID. Covers both cloud and self-hosted environments.
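
## Example Usage

A minimal sketch of a lookup, assuming the provider is already installed and configured elsewhere in the module. The variable, the `example` label, and the output name are hypothetical; only the data source type, `environment_id`, and `name` come from this page.

```terraform
# Hypothetical input: the ID of an environment that already exists.
variable "environment_id" {
  type        = string
  description = "ID of the environment to look up."
}

# Assumes the provider is configured elsewhere in the module.
data "anthropic_beta_environment" "example" {
  environment_id = var.environment_id
}

# Hypothetical output exposing one read-only attribute.
output "environment_name" {
  value = data.anthropic_beta_environment.example.name
}
```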



<!-- schema generated by tfplugindocs -->
## Schema

### Required

- `environment_id` (String) ID of the environment to look up.

### Optional

- `betas` (List of String) Values to send in the `anthropic-beta` header, in addition to `managed-agents-2026-04-01` (always sent) and the provider's `betas`.
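
A minimal sketch of passing extra header values for a single lookup. Both variables and the `with_betas` label are hypothetical, and no real beta name is implied; supply values that apply to your account.

```terraform
# Hypothetical input: the ID of an environment that already exists.
variable "environment_id" {
  type = string
}

# Hypothetical input: extra values for the anthropic-beta header.
variable "extra_betas" {
  type    = list(string)
  default = []
}

data "anthropic_beta_environment" "with_betas" {
  environment_id = var.environment_id

  # Sent in addition to managed-agents-2026-04-01 and the provider's betas.
  betas = var.extra_betas
}
```

There is no need to list `managed-agents-2026-04-01` here, since it is always sent.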

### Read-Only

- `archived_at` (String) RFC 3339 timestamp of when the environment was archived, or null if it is not archived.
- `config` (Attributes) Environment configuration, either Anthropic Cloud or self-hosted. (see [below for nested schema](#nestedatt--config))
- `created_at` (String) RFC 3339 timestamp of when the environment was created.
- `description` (String) User-provided description of the environment, or null when unset.
- `id` (String) The ID of this resource.
- `metadata` (Map of String) User-provided metadata key-value pairs.
- `name` (String) Human-readable name of the environment.
- `scope` (String) Visibility scope of the environment. `organization` means visible to all accounts; `account` means visible only to the owning account.
Available values: "organization", "account".
- `updated_at` (String) RFC 3339 timestamp of when the environment was last updated.
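
Because `archived_at` and `description` can be null, consumers may want to handle those cases explicitly. One possible sketch, assuming Terraform 1.2 or later for `postcondition`; the variable, the `active` label, the output, and the `team` metadata key are hypothetical.

```terraform
# Hypothetical input: the ID of an environment that already exists.
variable "environment_id" {
  type = string
}

data "anthropic_beta_environment" "active" {
  environment_id = var.environment_id

  lifecycle {
    # Raise an error if the environment has been archived (Terraform 1.2+).
    postcondition {
      condition     = self.archived_at == null
      error_message = "The environment is archived."
    }
  }
}

# Hypothetical output summarizing a few read-only attributes.
output "environment_summary" {
  value = {
    scope = data.anthropic_beta_environment.active.scope

    # coalesce() skips null and empty strings, so the fallback covers both.
    description = coalesce(data.anthropic_beta_environment.active.description, "(none)")

    # "team" is a hypothetical key; try() yields null when it is absent.
    team = try(data.anthropic_beta_environment.active.metadata["team"], null)
  }
}
```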

<a id="nestedatt--config"></a>
### Nested Schema for `config`

Read-Only:

- `cloud` (Attributes) Configuration for an Anthropic Cloud environment. (see [below for nested schema](#nestedatt--config--cloud))
- `self_hosted` (Attributes) Configuration for a self-hosted environment. (see [below for nested schema](#nestedatt--config--self_hosted))
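
A sketch of telling the two environment types apart, assuming exactly one of `cloud` and `self_hosted` is non-null (this page does not state that explicitly). The variable, label, and output names are hypothetical.

```terraform
# Hypothetical input: the ID of an environment that already exists.
variable "environment_id" {
  type = string
}

data "anthropic_beta_environment" "example" {
  environment_id = var.environment_id
}

locals {
  # try() guards against config itself being null.
  is_cloud = try(data.anthropic_beta_environment.example.config.cloud, null) != null
}

# Assumption: an environment that is not cloud is self-hosted.
output "environment_type" {
  value = local.is_cloud ? "cloud" : "self_hosted"
}
```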

<a id="nestedatt--config--cloud"></a>
### Nested Schema for `config.cloud`

Read-Only:

- `networking` (Attributes) Network configuration policy. (see [below for nested schema](#nestedatt--config--cloud--networking))
- `packages` (Attributes) Package manager configuration. (see [below for nested schema](#nestedatt--config--cloud--packages))

<a id="nestedatt--config--cloud--networking"></a>
### Nested Schema for `config.cloud.networking`

Read-Only:

- `limited` (Attributes) Network policy type (see [below for nested schema](#nestedatt--config--cloud--networking--limited))
- `unrestricted` (Attributes) Network policy type (see [below for nested schema](#nestedatt--config--cloud--networking--unrestricted))
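
A sketch of reporting which network policy is in effect, assuming the active policy's attribute is non-null and the other is null. The variable, label, output name, and the `not_applicable` fallback string are hypothetical.

```terraform
# Hypothetical input: the ID of an environment that already exists.
variable "environment_id" {
  type = string
}

data "anthropic_beta_environment" "example" {
  environment_id = var.environment_id
}

locals {
  # Falls back to null if config.cloud is null (assumed for self-hosted environments).
  networking = try(data.anthropic_beta_environment.example.config.cloud.networking, null)

  # Assumption: only the active policy is non-null.
  is_limited      = try(local.networking.limited, null) != null
  is_unrestricted = try(local.networking.unrestricted, null) != null
}

output "network_policy" {
  value = local.is_limited ? "limited" : (local.is_unrestricted ? "unrestricted" : "not_applicable")
}
```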

<a id="nestedatt--config--cloud--networking--limited"></a>
### Nested Schema for `config.cloud.networking.limited`

Read-Only:

- `allow_mcp_servers` (Boolean) Permits outbound access to MCP server endpoints configured on the agent, beyond those listed in the `allowed_hosts` array.
- `allow_package_managers` (Boolean) Permits outbound access to public package registries (PyPI, npm, etc.) beyond those listed in the `allowed_hosts` array.
- `allowed_hosts` (List of String) Domains the container can reach.
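
A sketch of inspecting the limited policy, for example to see whether a host your workload needs is listed. The variables, label, and output are hypothetical, and the check is an exact string match against `allowed_hosts`, which may differ from how the service itself matches domains.

```terraform
# Hypothetical inputs: an existing environment ID and a host to look for.
variable "environment_id" {
  type = string
}

variable "required_host" {
  type = string
}

data "anthropic_beta_environment" "example" {
  environment_id = var.environment_id
}

locals {
  # Falls back to null if any parent attribute is null.
  limited = try(data.anthropic_beta_environment.example.config.cloud.networking.limited, null)
}

output "limited_network_access" {
  value = {
    # Exact match only; false when the policy or the host list is null.
    host_listed = try(contains(local.limited.allowed_hosts, var.required_host), false)

    # These flags permit access beyond allowed_hosts.
    mcp_servers      = try(local.limited.allow_mcp_servers, null)
    package_managers = try(local.limited.allow_package_managers, null)
  }
}
```

A `false` value for `host_listed` does not prove the host is unreachable: either flag, or an unrestricted policy, may still permit access.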


<a id="nestedatt--config--cloud--networking--unrestricted"></a>
### Nested Schema for `config.cloud.networking.unrestricted`

No nested attributes are documented for this object.



<a id="nestedatt--config--cloud--packages"></a>
### Nested Schema for `config.cloud.packages`

Read-Only:

- `apt` (List of String) Ubuntu/Debian packages to install.
- `cargo` (List of String) Rust packages to install.
- `gem` (List of String) Ruby packages to install.
- `go` (List of String) Go packages to install.
- `npm` (List of String) Node.js packages to install.
- `pip` (List of String) Python packages to install.
- `type` (String) Package configuration type.
Available values: "packages".



<a id="nestedatt--config--self_hosted"></a>
### Nested Schema for `config.self_hosted`

No nested attributes are documented for this object.
