---
# generated by https://github.com/hashicorp/terraform-plugin-docs
page_title: "anthropic_beta_environments Data Source - Anthropic"
subcategory: ""
description: |-
  Lists environments, optionally including archived ones.
---

# anthropic_beta_environments (Data Source)

Lists environments, optionally including archived ones.

<!-- schema generated by tfplugindocs -->
## Schema

### Optional

- `betas` (List of String) Values to send in the `anthropic-beta` header, in addition to `managed-agents-2026-04-01` (always sent) and the provider's `betas`.
- `include_archived` (Boolean) Whether to include archived environments in the response.
- `max_items` (Number) Maximum number of items to fetch. If unset or 0, all items are fetched.
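
A minimal sketch that sets all three optional arguments, assuming the `anthropic` provider is already configured. The label `capped`, the variable `extra_betas`, and the limit of 50 are hypothetical choices for illustration.

```terraform
# Hypothetical variable: extra values for the anthropic-beta header.
variable "extra_betas" {
  type    = list(string)
  default = []
}

# Assumes the anthropic provider is configured elsewhere.
# The label "capped" and the limit of 50 are illustrative.
data "anthropic_beta_environments" "capped" {
  betas            = var.extra_betas # added to managed-agents-2026-04-01 and the provider's betas
  include_archived = true            # also return archived environments
  max_items        = 50              # unset or 0 fetches all items
}
```

`managed-agents-2026-04-01` is always sent, so it does not need to appear in `extra_betas`.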

### Read-Only

- `items` (Attributes List) The environments returned by the data source (see [below for nested schema](#nestedatt--items))
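
Because `items` is a list, standard Terraform list expressions apply to it. A minimal sketch, assuming the `anthropic` provider is already configured; the label `all` and both output names are hypothetical.

```terraform
# Assumes the anthropic provider is configured elsewhere.
# max_items is unset, so all items are fetched.
data "anthropic_beta_environments" "all" {}

# Hypothetical output: the ID of every returned environment.
output "environment_ids" {
  value = data.anthropic_beta_environments.all.items[*].id
}

# Hypothetical output: how many environments were returned.
output "environment_count" {
  value = length(data.anthropic_beta_environments.all.items)
}
```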

<a id="nestedatt--items"></a>
### Nested Schema for `items`

Read-Only:

- `archived_at` (String) RFC 3339 timestamp of when the environment was archived, or null if it is not archived.
- `config` (Attributes) Environment configuration, either Anthropic Cloud or self-hosted (see [below for nested schema](#nestedatt--items--config))
- `created_at` (String) RFC 3339 timestamp of when the environment was created.
- `description` (String) User-provided description of the environment, or null if unset.
- `id` (String) Environment identifier (e.g., `env_...`).
- `metadata` (Map of String) User-provided metadata key-value pairs.
- `name` (String) Human-readable name of the environment.
- `scope` (String) Visibility scope of the environment. `organization` means visible to all accounts; `account` means visible only to the owning account. Available values: `organization`, `account`.
- `updated_at` (String) RFC 3339 timestamp of when the environment was last updated.
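
These attributes can be combined to filter the list on the Terraform side. A minimal sketch that separates active, organization-wide environments from archived ones, assuming the `anthropic` provider is already configured; the label `with_archived` and both output names are hypothetical.

```terraform
# Assumes the anthropic provider is configured elsewhere.
data "anthropic_beta_environments" "with_archived" {
  include_archived = true
}

# Hypothetical output: ID => name for active, organization-scoped environments.
output "shared_environments" {
  value = {
    for env in data.anthropic_beta_environments.with_archived.items :
    env.id => env.name
    if env.scope == "organization" && env.archived_at == null
  }
}

# Hypothetical output: ID => archive timestamp for archived environments.
output "archived_environments" {
  value = {
    for env in data.anthropic_beta_environments.with_archived.items :
    env.id => env.archived_at
    if env.archived_at != null
  }
}
```

The maps are keyed by `id` rather than `name` because the schema does not state that names are unique, and a duplicate key makes a `for` expression fail.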

<a id="nestedatt--items--config"></a>
### Nested Schema for `items.config`

Read-Only:

- `cloud` (Attributes) Configuration for an Anthropic Cloud environment (see [below for nested schema](#nestedatt--items--config--cloud))
- `self_hosted` (Attributes) Configuration for a self-hosted environment (see [below for nested schema](#nestedatt--items--config--self_hosted))

<a id="nestedatt--items--config--cloud"></a>
### Nested Schema for `items.config.cloud`

Read-Only:

- `networking` (Attributes) Network configuration policy (see [below for nested schema](#nestedatt--items--config--cloud--networking))
- `packages` (Attributes) Package manager configuration (see [below for nested schema](#nestedatt--items--config--cloud--packages))

<a id="nestedatt--items--config--cloud--networking"></a>
### Nested Schema for `items.config.cloud.networking`

Read-Only:

- `limited` (Attributes) Network policy that limits outbound access to explicitly allowed destinations (see [below for nested schema](#nestedatt--items--config--cloud--networking--limited))
- `unrestricted` (Attributes) Network policy that does not restrict access (see [below for nested schema](#nestedatt--items--config--cloud--networking--unrestricted))
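
One possible use of these two attributes is to flag environments that use the unrestricted policy. A minimal sketch, assuming the `anthropic` provider is already configured, Terraform 1.5 or later (for `check` blocks), and that `unrestricted` is non-null only when that policy is active; the label `network_audit`, the local `unrestricted_ids`, and the check name are hypothetical.

```terraform
# Assumes the anthropic provider is configured elsewhere.
data "anthropic_beta_environments" "network_audit" {}

locals {
  # Hypothetical local. Assumption: unrestricted is null unless that policy is active.
  # try() yields null when a parent attribute such as cloud is null.
  unrestricted_ids = [
    for env in data.anthropic_beta_environments.network_audit.items : env.id
    if try(env.config.cloud.networking.unrestricted, null) != null
  ]
}

# Hypothetical check: reports any environment using the unrestricted policy.
check "no_unrestricted_networking" {
  assert {
    condition     = length(local.unrestricted_ids) == 0
    error_message = "Unrestricted networking: ${join(", ", local.unrestricted_ids)}"
  }
}
```

A failed `check` assertion produces a warning and does not block the plan or apply.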

<a id="nestedatt--items--config--cloud--networking--limited"></a>
### Nested Schema for `items.config.cloud.networking.limited`

Read-Only:

- `allow_mcp_servers` (Boolean) Whether outbound access is permitted to MCP server endpoints configured on the agent, beyond the hosts listed in `allowed_hosts`.
- `allow_package_managers` (Boolean) Whether outbound access is permitted to public package registries (PyPI, npm, etc.), beyond the hosts listed in `allowed_hosts`.
- `allowed_hosts` (List of String) Domains the container can reach.
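
Both boolean flags grant access beyond `allowed_hosts`, so reviewing an environment's outbound access means reading all three attributes together. A minimal sketch, assuming the `anthropic` provider is already configured and that `limited` is null when that policy is not in use; the label `limited_audit`, the output name, and the map keys are hypothetical.

```terraform
# Assumes the anthropic provider is configured elsewhere.
data "anthropic_beta_environments" "limited_audit" {}

# Hypothetical output: ID => outbound access settings.
output "limited_network_access" {
  value = {
    for env in data.anthropic_beta_environments.limited_audit.items :
    env.id => {
      hosts            = env.config.cloud.networking.limited.allowed_hosts
      mcp_servers      = env.config.cloud.networking.limited.allow_mcp_servers
      package_managers = env.config.cloud.networking.limited.allow_package_managers
    }
    # Assumption: limited is null unless that policy is active.
    if try(env.config.cloud.networking.limited, null) != null
  }
}
```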


<a id="nestedatt--items--config--cloud--networking--unrestricted"></a>
### Nested Schema for `items.config.cloud.networking.unrestricted`

No attributes are documented for this object.


<a id="nestedatt--items--config--cloud--packages"></a>
### Nested Schema for `items.config.cloud.packages`

Read-Only:

- `apt` (List of String) Ubuntu/Debian packages to install.
- `cargo` (List of String) Rust packages to install.
- `gem` (List of String) Ruby packages to install.
- `go` (List of String) Go packages to install.
- `npm` (List of String) Node.js packages to install.
- `pip` (List of String) Python packages to install.
- `type` (String) Package configuration type. Available values: `packages`.
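
The package lists can be searched to find environments that install a given dependency. A minimal sketch for `pip`, assuming the `anthropic` provider is already configured; the label `package_audit`, the variable `pip_package` and its default, and the output name are hypothetical.

```terraform
# Assumes the anthropic provider is configured elsewhere.
data "anthropic_beta_environments" "package_audit" {}

# Hypothetical variable: the package name to look for.
variable "pip_package" {
  type    = string
  default = "requests"
}

# Hypothetical output. contains() needs an exact match with a list entry.
output "environments_with_pip_package" {
  value = [
    for env in data.anthropic_beta_environments.package_audit.items : env.id
    # try() yields false when cloud, packages, or pip is null.
    if try(contains(env.config.cloud.packages.pip, var.pip_package), false)
  ]
}
```

The same expression works for the other package managers by replacing `pip` with `apt`, `cargo`, `gem`, `go`, or `npm`.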



<a id="nestedatt--items--config--self_hosted"></a>
### Nested Schema for `items.config.self_hosted`

No attributes are documented for this object.
