---
# generated by https://github.com/hashicorp/terraform-plugin-docs
page_title: "anthropic_beta_external_storage Data Source - Anthropic"
subcategory: ""
description: |-
  A storage bucket in your organization's own cloud account. Anthropic writes inference data to it from each workspace it is attached to.
  External Storage requires an organization-level credential. The API returns a 404 if Anthropic has not enabled External Storage for your organization.
  Creating storage also activates it, and activation is when Anthropic checks the bucket, so set up the bucket and Anthropic's access to it first. If a check fails, the apply fails and lists the failed checks, and the next apply replaces the storage. Access to a Google Cloud Storage bucket takes 10 minutes to start working after it is granted. Terraform doesn't activate storage that it imports. To use the storage, attach it to a workspace with inference_data_privacy on anthropic_beta_workspace.
  The API refuses to delete storage that is in use. In that case a destroy, or a change that replaces the storage, fails with the API's error message, and Terraform keeps the storage in its state. If the storage is draining, a refused delete can still start a removal that cannot be undone: status.draining.removal_started is then true, and another destroy finishes the removal.
---

# anthropic_beta_external_storage (Data Source)

A storage bucket in your organization's own cloud account. Anthropic writes inference data to it from each workspace it is attached to.

External Storage requires an organization-level credential. The API returns a 404 if Anthropic has not enabled External Storage for your organization.

This data source only reads existing storage; the create, import, and destroy behavior described on this page applies when Terraform manages the storage as a resource. Creating storage also activates it, and activation is when Anthropic checks the bucket, so set up the bucket and Anthropic's access to it first. If a check fails, the apply fails and lists the failed checks, and the next apply replaces the storage. Access to a Google Cloud Storage bucket takes 10 minutes to start working after it is granted. Terraform doesn't activate storage that it imports. To use the storage, attach it to a workspace with `inference_data_privacy` on `anthropic_beta_workspace`.
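
Because storage can exist without being activated, a configuration that reads it may want to stop early in that case. This is a minimal sketch, assuming the `anthropic` provider is already declared and configured with an organization-level credential, and Terraform 1.2 or later (for `postcondition`). The storage's status is one of `pending_configuration`, `available`, `active` or `draining`, and `pending_configuration` means that it is registered but not yet activated. The variable, data source, and output names are hypothetical.

```terraform
# Hypothetical input: the ID of storage that already exists.
variable "external_storage_id" {
  type = string
}

data "anthropic_beta_external_storage" "activated" {
  external_storage_id = var.external_storage_id

  lifecycle {
    postcondition {
      # pending_configuration is the status of storage that is not yet activated.
      condition     = self.status.pending_configuration == null
      error_message = "The external storage has not been activated yet."
    }
  }
}

# Expose the ID for whatever configuration attaches the storage to a workspace.
output "activated_storage_id" {
  value = data.anthropic_beta_external_storage.activated.id
}
```

A failed postcondition raises an error as soon as the data source is read, before anything that depends on it is changed.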

The API refuses to delete storage that is in use. In that case a destroy, or a change that replaces the storage, fails with the API's error message, and Terraform keeps the storage in its state. If the storage is `draining`, a refused delete can still start a removal that cannot be undone: `status.draining.removal_started` is then true, and another destroy finishes the removal.
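
One way to notice an irreversible removal is to read `status.draining.removal_started` on every plan. The sketch below assumes a configured `anthropic` provider and Terraform 1.5 or later (for `check` blocks). The variable, check, and data source names are hypothetical.

```terraform
# Hypothetical input: the ID of the storage to watch.
variable "watched_storage_id" {
  type = string
}

check "external_storage_not_being_removed" {
  data "anthropic_beta_external_storage" "watched" {
    external_storage_id = var.watched_storage_id
  }

  assert {
    # try() falls back to false if the attribute can't be read.
    condition     = try(data.anthropic_beta_external_storage.watched.status.draining.removal_started, false) != true
    error_message = "Removal of this storage has started and cannot be undone; another destroy finishes it."
  }
}
```

A failed `check` assertion is reported as a warning, so the rest of the plan or apply still runs.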



<!-- schema generated by tfplugindocs -->
## Schema

### Required

- `external_storage_id` (String) The External Storage ID, which starts with `estrg_`. When you use Claude Platform on AWS, storage whose `provider_config.type` is `aws` is identified by its bucket ARN instead: `arn:<partition>:s3:::<bucket_name>`, where `<partition>` is the partition of the bucket's region.
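
The two ID forms can be passed as in this minimal sketch, which assumes a configured `anthropic` provider. The `estrg_example` ID and the variable and data source names are hypothetical placeholders; use only the form that matches how you access the API.

```terraform
# Standard form: an ID that starts with estrg_ (hypothetical value).
data "anthropic_beta_external_storage" "by_id" {
  external_storage_id = "estrg_example"
}

# Hypothetical input: the partition of the bucket's region.
variable "aws_partition" {
  type    = string
  default = "aws"
}

# Hypothetical input: the S3 bucket name, without s3://.
variable "bucket_name" {
  type = string
}

# Claude Platform on AWS form: arn:<partition>:s3:::<bucket_name>.
data "anthropic_beta_external_storage" "by_arn" {
  external_storage_id = "arn:${var.aws_partition}:s3:::${var.bucket_name}"
}
```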

### Optional

- `betas` (List of String) Values to send in the `anthropic-beta` header, in addition to `efs-2026-10-01` (always sent) and the provider's `betas`.
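
As a small sketch of adding a header value for this data source only, assuming a configured `anthropic` provider; the storage ID, the beta value, and the data source name are hypothetical placeholders, not real values:

```terraform
data "anthropic_beta_external_storage" "with_beta" {
  external_storage_id = "estrg_example" # hypothetical ID

  # Hypothetical beta value. efs-2026-10-01 is always sent, so it is not listed here.
  betas = ["example-beta-value"]
}
```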

### Read-Only

- `created_at` (String) When the storage was created.
- `display_name` (String) Human-friendly display name. Null if none was set.
- `id` (String) The External Storage ID, which starts with `estrg_`. When you use Claude Platform on AWS, storage whose `provider_config.type` is `aws` is identified by its bucket ARN instead: `arn:<partition>:s3:::<bucket_name>`, where `<partition>` is the partition of the bucket's region.
- `provider_config` (Attributes) (see [below for nested schema](#nestedatt--provider_config))
- `setup_template_version` (String) The version of Anthropic's setup template that matches the IAM role names this storage was found to use at activation. Null if no version was recorded, for example when the storage is not yet activated or is not on S3.
- `status` (Attributes) (see [below for nested schema](#nestedatt--status))
- `updated_at` (String) When the storage was last updated.
- `user_profile_id` (String) The user profile the storage is bound to, or null.
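
Several of these attributes can be null, which breaks string interpolation. A minimal sketch of supplying fallbacks, assuming a configured `anthropic` provider; the storage ID, the fallback text, and the data source and output names are hypothetical:

```terraform
data "anthropic_beta_external_storage" "labelled" {
  external_storage_id = "estrg_example" # hypothetical ID
}

output "storage_label" {
  # coalesce() returns the first value that is neither null nor empty,
  # so the ID is used when no display name was set.
  value = coalesce(
    data.anthropic_beta_external_storage.labelled.display_name,
    data.anthropic_beta_external_storage.labelled.id,
  )
}

output "setup_template_version" {
  # Null for storage that is not yet activated or not on S3.
  value = coalesce(
    data.anthropic_beta_external_storage.labelled.setup_template_version,
    "not recorded",
  )
}
```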

<a id="nestedatt--provider_config"></a>
### Nested Schema for `provider_config`

Read-Only:

- `aws` (Attributes) (see [below for nested schema](#nestedatt--provider_config--aws))
- `gcp` (Attributes) (see [below for nested schema](#nestedatt--provider_config--gcp))

<a id="nestedatt--provider_config--aws"></a>
### Nested Schema for `provider_config.aws`

Read-Only:

- `account_id` (String) 12-digit ID of the AWS account that owns the bucket.
- `bucket_name` (String) The bucket's name, without `s3://`.
- `region` (String) The bucket's AWS region.


<a id="nestedatt--provider_config--gcp"></a>
### Nested Schema for `provider_config.gcp`

Read-Only:

- `bucket_name` (String) The bucket's name, without `gs://`.
- `project_number` (String) Number of the Google Cloud project that holds the bucket.
- `region` (String) The bucket's Google Cloud region.
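
Since `bucket_name` omits the `s3://` or `gs://` prefix, a full bucket URI has to be rebuilt from whichever block is set. This sketch assumes a configured `anthropic` provider and that exactly one of `provider_config.aws` and `provider_config.gcp` is non-null; the storage ID and the data source, local, and output names are hypothetical.

```terraform
data "anthropic_beta_external_storage" "bucket" {
  external_storage_id = "estrg_example" # hypothetical ID
}

locals {
  provider_config = data.anthropic_beta_external_storage.bucket.provider_config

  # Assumption: when aws is null, gcp is set.
  bucket_uri = (
    local.provider_config.aws != null
    ? "s3://${local.provider_config.aws.bucket_name}"
    : "gs://${local.provider_config.gcp.bucket_name}"
  )
}

output "bucket_uri" {
  value = local.bucket_uri
}
```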



<a id="nestedatt--status"></a>
### Nested Schema for `status`

Read-Only:

- `active` (Attributes) (see [below for nested schema](#nestedatt--status--active))
- `available` (Attributes) (see [below for nested schema](#nestedatt--status--available))
- `draining` (Attributes) (see [below for nested schema](#nestedatt--status--draining))
- `pending_configuration` (Attributes) (see [below for nested schema](#nestedatt--status--pending_configuration))
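
To turn `status` into a single name, one option is to pick the attribute that is set. This is a sketch, assuming a configured `anthropic` provider and that only the attribute for the current status is non-null; the storage ID and the data source and output names are hypothetical.

```terraform
data "anthropic_beta_external_storage" "status_source" {
  external_storage_id = "estrg_example" # hypothetical ID
}

output "storage_status" {
  # Assumption: only the current status attribute is non-null.
  # one() returns that attribute's name, null if none is set,
  # and raises an error if more than one is set.
  value = one([
    for name, detail in data.anthropic_beta_external_storage.status_source.status :
    name if detail != null
  ])
}
```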

<a id="nestedatt--status--active"></a>
### Nested Schema for `status.active`

Read-Only:

- `healthy` (Boolean) Whether the bucket passed its latest recorded check. It can stay `true` after the bucket stops working, so don't use it for monitoring.
- `last_checked_at` (String) When the bucket's latest recorded check ran, in RFC 3339 format.


<a id="nestedatt--status--available"></a>
### Nested Schema for `status.available`

Read-Only:

- `healthy` (Boolean) Whether the bucket passed its latest recorded check. It can stay `true` after the bucket stops working, so don't use it for monitoring.
- `last_checked_at` (String) When the bucket's latest recorded check ran, in RFC 3339 format.


<a id="nestedatt--status--draining"></a>
### Nested Schema for `status.draining`

Read-Only:

- `healthy` (Boolean) Whether the bucket passed its latest recorded check. It can stay `true` after the bucket stops working, so don't use it for monitoring.
- `last_checked_at` (String) When the bucket's latest recorded check ran, in RFC 3339 format.
- `removal_started` (Boolean) True once a delete has started removing this storage. The removal can't be undone: the storage can no longer be attached, and another delete finishes the removal.
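
The `active`, `available`, and `draining` statuses share `healthy` and `last_checked_at`, so the latest recorded check can be read without knowing the status in advance. A minimal sketch, assuming a configured `anthropic` provider and that inactive status attributes are null; the storage ID and the data source, local, and output names are hypothetical.

```terraform
data "anthropic_beta_external_storage" "checked" {
  external_storage_id = "estrg_example" # hypothetical ID
}

locals {
  storage_status = data.anthropic_beta_external_storage.checked.status
}

output "latest_recorded_check" {
  # Assumption: inactive statuses are null, so reading their attributes errors
  # and try() moves on. Both values are null when none of the three is set.
  value = {
    healthy = try(
      local.storage_status.active.healthy,
      local.storage_status.available.healthy,
      local.storage_status.draining.healthy,
      null,
    )
    last_checked_at = try(
      local.storage_status.active.last_checked_at,
      local.storage_status.available.last_checked_at,
      local.storage_status.draining.last_checked_at,
      null,
    )
  }
}
```

Reporting `healthy` next to `last_checked_at` shows how old the result is; the output is informational and is not a substitute for monitoring.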


<a id="nestedatt--status--pending_configuration"></a>
### Nested Schema for `status.pending_configuration`
