---
# generated by https://github.com/hashicorp/terraform-plugin-docs
page_title: "anthropic_beta_external_storages Data Source - Anthropic"
subcategory: ""
description: |-
  
---

# anthropic_beta_external_storages (Data Source)

Lists External Storage, optionally filtered by user profile ID.

<!-- schema generated by tfplugindocs -->
## Schema

### Optional

- `betas` (List of String) Values to send in the `anthropic-beta` header, in addition to `efs-2026-10-01` (always sent) and the provider's `betas`.
- `max_items` (Number) Maximum number of items to fetch. If unset or 0, all items are fetched.
- `user_profile_ids` (List of String) Returns only External Storage bound to one of these user profile IDs (`uprof_...`). An empty-string entry (`""`) matches storage that is not bound to any user profile, while an empty list matches nothing. Accepts at most 10 entries, counting repeats.
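
The optional arguments above might be combined as in the following minimal sketch. It assumes the provider is already configured; the label `selected`, the output name, the limit of 50, and the profile ID `uprof_example` are hypothetical placeholders.

```terraform
# Assumes the Anthropic provider is configured elsewhere.
data "anthropic_beta_external_storages" "selected" {
  user_profile_ids = [
    "uprof_example", # hypothetical placeholder: replace with a real profile ID
    "",              # also match storage bound to no user profile
  ]

  # Stop after 50 items (arbitrary value); omit or set to 0 to fetch all.
  max_items = 50
}

# Hypothetical output listing the ID of each matching storage.
output "selected_storage_ids" {
  value = [for s in data.anthropic_beta_external_storages.selected.items : s.id]
}
```

If `user_profile_ids` is built from a variable, keep in mind that `[]` returns no items rather than all of them.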

### Read-Only

- `items` (Attributes List) The items returned by the data source (see [below for nested schema](#nestedatt--items))

<a id="nestedatt--items"></a>
### Nested Schema for `items`

Read-Only:

- `created_at` (String)
- `display_name` (String) Human-friendly display name. Null if none was set.
- `id` (String) The External Storage ID, which starts with `estrg_`. On Claude Platform on AWS, storage whose `provider_config.type` is `aws` uses its bucket ARN as its ID instead: `arn:<partition>:s3:::<bucket_name>`, where `<partition>` is the partition of the bucket's region.
- `provider_config` (Attributes) (see [below for nested schema](#nestedatt--items--provider_config))
- `setup_template_version` (String) The version of Anthropic's setup template that matches the IAM role names this storage was found to use at activation. Null if no version was recorded, for example when the storage is not yet activated or is not on S3.
- `status` (Attributes) (see [below for nested schema](#nestedatt--items--status))
- `updated_at` (String)
- `user_profile_id` (String) The ID of the user profile the storage is bound to, or null if it is not bound to one.
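
Because `display_name` can be null and `id` can take two forms, consuming code may need to handle both cases. A minimal sketch, assuming Terraform 1.3 or later (for `startswith`) and a configured provider; the label `all` and the output names are hypothetical.

```terraform
# Assumes a configured provider; no arguments means all items are fetched.
data "anthropic_beta_external_storages" "all" {}

# Hypothetical output: ID => label, falling back to the ID when no name is set.
output "storage_labels" {
  value = {
    for s in data.anthropic_beta_external_storages.all.items :
    s.id => coalesce(s.display_name, s.id)
  }
}

# Hypothetical output: IDs that are bucket ARNs rather than `estrg_` IDs.
# `startswith` assumes Terraform 1.3 or later.
output "arn_style_ids" {
  value = [
    for s in data.anthropic_beta_external_storages.all.items :
    s.id if startswith(s.id, "arn:")
  ]
}
```

Matching on `arn:` alone avoids hard-coding a single partition.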

<a id="nestedatt--items--provider_config"></a>
### Nested Schema for `items.provider_config`

Read-Only:

- `aws` (Attributes) (see [below for nested schema](#nestedatt--items--provider_config--aws))
- `gcp` (Attributes) (see [below for nested schema](#nestedatt--items--provider_config--gcp))

<a id="nestedatt--items--provider_config--aws"></a>
### Nested Schema for `items.provider_config.aws`

Read-Only:

- `account_id` (String) 12-digit ID of the AWS account that owns the bucket.
- `bucket_name` (String) The bucket's name, without `s3://`.
- `region` (String) The bucket's AWS region.


<a id="nestedatt--items--provider_config--gcp"></a>
### Nested Schema for `items.provider_config.gcp`

Read-Only:

- `bucket_name` (String) The bucket's name, without `gs://`.
- `project_number` (String) Number of the Google Cloud project that holds the bucket.
- `region` (String) The bucket's Google Cloud region.
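
Both `bucket_name` attributes omit the URI scheme, so a full bucket URI has to be rebuilt from whichever provider block is populated. One possible sketch, assuming the block for the unused cloud is null; the label `all` and the local and output names are hypothetical.

```terraform
# Assumes a configured provider.
data "anthropic_beta_external_storages" "all" {}

locals {
  # Assumption: `aws` is null for storage that is not on S3.
  s3_uris = {
    for s in data.anthropic_beta_external_storages.all.items :
    s.id => "s3://${s.provider_config.aws.bucket_name}"
    if s.provider_config.aws != null
  }

  # Assumption: `gcp` is null for storage that is not on Google Cloud.
  gcs_uris = {
    for s in data.anthropic_beta_external_storages.all.items :
    s.id => "gs://${s.provider_config.gcp.bucket_name}"
    if s.provider_config.gcp != null
  }
}

# Hypothetical output: storage ID => bucket URI across both clouds.
output "bucket_uris" {
  value = merge(local.s3_uris, local.gcs_uris)
}
```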



<a id="nestedatt--items--status"></a>
### Nested Schema for `items.status`

Read-Only:

- `active` (Attributes) (see [below for nested schema](#nestedatt--items--status--active))
- `available` (Attributes) (see [below for nested schema](#nestedatt--items--status--available))
- `draining` (Attributes) (see [below for nested schema](#nestedatt--items--status--draining))
- `pending_configuration` (Attributes) (see [below for nested schema](#nestedatt--items--status--pending_configuration))
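
The status is exposed as four nested attributes rather than a single string. A minimal sketch for deriving a status name, assuming at most one of the four is non-null for each item; the label `all` and the output name are hypothetical.

```terraform
# Assumes a configured provider.
data "anthropic_beta_external_storages" "all" {}

# Hypothetical output: storage ID => name of the populated status attribute.
output "status_by_id" {
  value = {
    for s in data.anthropic_beta_external_storages.all.items :
    # Assumption: at most one status attribute is non-null per item.
    s.id => one([for name, detail in s.status : name if detail != null])
  }
}
```

`one` returns null for an empty list and fails if the list has more than one element, so a broken assumption surfaces as an error instead of a wrong value.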

<a id="nestedatt--items--status--active"></a>
### Nested Schema for `items.status.active`

Read-Only:

- `healthy` (Boolean) Whether the bucket passed its latest recorded check. It can stay `true` after the bucket stops working, so don't use it for monitoring.
- `last_checked_at` (String) When the bucket's latest recorded check ran, in RFC 3339 format.
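
Since `healthy` only reflects the latest recorded check, it may be clearer to report it together with `last_checked_at`. An informational sketch (not a monitoring setup), assuming `active` is null for storage in other states; the label `all`, the output name, and the date layout are hypothetical.

```terraform
# Assumes a configured provider.
data "anthropic_beta_external_storages" "all" {}

# Hypothetical output: last recorded check for each active storage.
output "active_last_checks" {
  value = {
    for s in data.anthropic_beta_external_storages.all.items :
    s.id => {
      healthy = s.status.active.healthy
      # `formatdate` parses RFC 3339; `try` yields null if no timestamp is set.
      checked = try(formatdate("YYYY-MM-DD hh:mm ZZZ", s.status.active.last_checked_at), null)
    }
    # Assumption: `active` is null unless the storage is active.
    if s.status.active != null
  }
}
```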


<a id="nestedatt--items--status--available"></a>
### Nested Schema for `items.status.available`

Read-Only:

- `healthy` (Boolean) Whether the bucket passed its latest recorded check. It can stay `true` after the bucket stops working, so don't use it for monitoring.
- `last_checked_at` (String) When the bucket's latest recorded check ran, in RFC 3339 format.


<a id="nestedatt--items--status--draining"></a>
### Nested Schema for `items.status.draining`

Read-Only:

- `healthy` (Boolean) Whether the bucket passed its latest recorded check. It can stay `true` after the bucket stops working, so don't use it for monitoring.
- `last_checked_at` (String) When the bucket's latest recorded check ran, in RFC 3339 format.
- `removal_started` (Boolean) `true` once a delete has started removing this storage. Removal can't be undone: the storage can no longer be attached, and another delete finishes the removal.
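
To find storage that is partway through removal, one option is to filter on `removal_started`. A minimal sketch, assuming `draining` is null for storage in other states; the label `all` and the output name are hypothetical.

```terraform
# Assumes a configured provider.
data "anthropic_beta_external_storages" "all" {}

# Hypothetical output: IDs of storage that can no longer be attached
# because removal has started.
output "removal_started_ids" {
  value = [
    for s in data.anthropic_beta_external_storages.all.items :
    # Assumption: `draining` may be null, so `try` falls back to false.
    s.id if try(s.status.draining.removal_started, false) == true
  ]
}
```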


<a id="nestedatt--items--status--pending_configuration"></a>
### Nested Schema for `items.status.pending_configuration`
