---
# generated by https://github.com/hashicorp/terraform-plugin-docs
page_title: "anthropic_beta_memories Data Source - Anthropic"
subcategory: ""
description: |-
  Lists the memories in a memory store.
---

# anthropic_beta_memories (Data Source)

Lists the memories in a memory store, optionally filtered by path prefix and depth.





<!-- schema generated by tfplugindocs -->
## Schema

### Required

- `memory_store_id` (String) The ID of the memory store to list memories from (`memstore_...`).
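
A minimal sketch that sets only the required argument and therefore lists the whole store. It assumes the `anthropic` provider is already configured; the variable `memory_store_id` and the label `all` are hypothetical names.

```terraform
# Hypothetical input variable holding an existing store ID (memstore_...).
variable "memory_store_id" {
  type = string
}

# Hypothetical label "all". With no optional arguments, every memory is listed
# and `content` is null on each item (the default `basic` view).
data "anthropic_beta_memories" "all" {
  memory_store_id = var.memory_store_id
}
```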

### Optional

- `betas` (List of String) Values to send in the `anthropic-beta` header, in addition to `agent-memory-2026-07-22` (always sent) and the provider's `betas`.
- `depth` (Number) How far below `path_prefix` to list. Defaults to `0`, which lists every memory below the prefix.

  Pass `1` to list only the direct children. Deeper memories are then grouped into `memory_prefix` items.
- `max_items` (Number) Maximum number of items to fetch. If unset or 0, all items are fetched.
- `path_prefix` (String) Return only memories whose path starts with this prefix, such as `/notes/`. This value appears in request URLs. Do not include secrets or personally identifiable information.

  Omit it to list the whole store. The prefix must end with `/` and matches whole segments, so `/notes/` matches `/notes/todo.md` but not `/notes-archive/todo.md`.
- `view` (String) Whether each memory in the response includes `content`. Defaults to `basic`, which sets `content` to `null`.

  With `full`, a page holds at most 20 items.

  Available values: "basic", "full".
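
The optional arguments can be combined to browse one level of a store like a directory. This is a sketch, assuming the `anthropic` provider is already configured; the variable `memory_store_id`, the label `notes`, and the limit of 50 are hypothetical choices.

```terraform
# Hypothetical input variable holding an existing store ID (memstore_...).
variable "memory_store_id" {
  type = string
}

# Hypothetical label "notes".
data "anthropic_beta_memories" "notes" {
  memory_store_id = var.memory_store_id

  # Must end with "/"; matches /notes/todo.md but not /notes-archive/todo.md.
  path_prefix = "/notes/"

  # Direct children only; deeper memories are grouped into memory_prefix items.
  depth = 1

  # Include each memory's content in the response.
  view = "full"

  # Hypothetical cap on the number of items fetched.
  max_items = 50
}
```

Leave `view` unset when only paths, IDs, sizes, or hashes are needed, since `full` limits each page to 20 items.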

### Read-Only

- `items` (Attributes List) The items returned by the data source (see [below for nested schema](#nestedatt--items))
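
Because `items` is a list, a `for` expression can reshape it into a map keyed by path, which is unique within a store. A minimal sketch, assuming the `anthropic` provider is already configured; the names `memory_store_id`, `all`, and `memory_ids_by_path` are hypothetical.

```terraform
# Hypothetical input variable holding an existing store ID (memstore_...).
variable "memory_store_id" {
  type = string
}

# Hypothetical label "all".
data "anthropic_beta_memories" "all" {
  memory_store_id = var.memory_store_id
}

# Hypothetical output mapping each memory path to its ID (mem_...).
# The filter keeps only items of type "memory".
output "memory_ids_by_path" {
  value = {
    for item in data.anthropic_beta_memories.all.items :
    item.path => item.id if item.type == "memory"
  }
}
```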

<a id="nestedatt--items"></a>
### Nested Schema for `items`

Read-Only:

- `content` (String) The memory's UTF-8 text content, or `null` when the response uses `view=basic`.

The maximum size is 100 kB (102,400 bytes).
- `content_sha256` (String) Lowercase hex SHA-256 digest of the UTF-8 `content` bytes (64 characters). The server applies no normalization, so clients can compute the same hash locally for staleness checks and as the value for a `content_sha256` precondition on update. Always populated, regardless of `view`.
- `content_size_bytes` (Number) The size of the memory's `content` in UTF-8 bytes. It is set regardless of `view`.
- `created_at` (String) When this memory was created, in RFC 3339 format.
- `id` (String) The unique ID of the memory (`mem_...`). It stays the same when the memory's path changes.

  To retrieve, update, or delete the memory, pass this ID.
- `memory_store_id` (String) The ID of the memory store this memory belongs to (`memstore_...`).
- `memory_version_id` (String) The ID of the memory version that holds the memory's current content (`memver_...`).

  Memory versions don't have a flag that marks the latest one. To find the latest version, compare each version's ID with this field.

  See the [memory guide](https://platform.claude.com/docs/en/managed-agents/memory#audit-memory-changes) to learn more about memory versions.
- `path` (String) Hierarchical path of the memory within the store, e.g. `/projects/foo/notes.md`. Always starts with `/`. Paths are case-sensitive and unique within a store. Maximum 1,024 bytes.
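- `type` (String) The kind of item: `memory` for a single memory, or `memory_prefix` for a group of deeper memories (see `depth`). Available values: "memory", "memory_prefix".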
- `updated_at` (String) When the memory was last changed, in RFC 3339 format.

  To find out who made the change, look at `created_by` on the memory version that `memory_version_id` references.
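
The staleness check that `content_sha256` enables might look like the following sketch, which compares a local file with the stored memory. It assumes the `anthropic` provider is already configured and that a UTF-8 file exists at the local path; the file `todo.md` and the names `memory_store_id`, `notes`, `remote_hashes`, and `todo_differs` are hypothetical.

```terraform
# Hypothetical input variable holding an existing store ID (memstore_...).
variable "memory_store_id" {
  type = string
}

# The default `basic` view is enough: content_sha256 is always populated.
data "anthropic_beta_memories" "notes" {
  memory_store_id = var.memory_store_id
  path_prefix     = "/notes/"
}

locals {
  # Hypothetical map of memory path to server-side SHA-256 digest.
  remote_hashes = {
    for item in data.anthropic_beta_memories.notes.items :
    item.path => item.content_sha256 if item.type == "memory"
  }
}

# Hypothetical output: true when the memory is missing from the store or its
# digest differs from that of the assumed local file todo.md.
output "todo_differs" {
  value = (
    lookup(local.remote_hashes, "/notes/todo.md", "") != filesha256("${path.module}/todo.md")
  )
}
```

Terraform's `filesha256` hashes the file's raw bytes and returns a hex digest. Because the server applies no normalization, any byte difference, including line endings or a trailing newline, changes the result.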
