---
# generated by https://github.com/hashicorp/terraform-plugin-docs
page_title: "anthropic_beta_memory Data Source - Anthropic"
subcategory: ""
description: |-
  A text document at a path inside a memory store.
  content is null when the response uses view=basic. content_size_bytes and content_sha256 are always set, so you can detect changes without fetching the content. To retrieve, update, or delete a memory, pass its ID, which stays the same when its path changes.
  See the memory guide https://platform.claude.com/docs/en/managed-agents/memory#view-and-edit-memories to learn more about working with memories.
---

# anthropic_beta_memory (Data Source)

A text document at a path inside a memory store.

`content` is `null` when the response uses `view=basic`. `content_size_bytes` and `content_sha256` are always set, so you can detect changes without fetching the content. To retrieve, update, or delete a memory, pass its ID, which stays the same when its path changes.

See the [memory guide](https://platform.claude.com/docs/en/managed-agents/memory#view-and-edit-memories) to learn more about working with memories.
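
The following is a minimal sketch of a metadata-only read by ID, which is enough to detect changes without fetching the content. It assumes the `anthropic` provider is already declared and configured. The variable, data source, and output names are hypothetical.

```terraform
# Hypothetical inputs: supply your own IDs.
variable "memory_store_id" {
  type = string # memstore_...
}

variable "memory_id" {
  type = string # mem_...
}

# With view = "basic", `content` is null but the hash and size are still set.
data "anthropic_beta_memory" "metadata" {
  memory_store_id = var.memory_store_id
  memory_id       = var.memory_id
  view            = "basic"
}

# A different hash between runs means the content changed.
output "memory_fingerprint" {
  value = {
    path       = data.anthropic_beta_memory.metadata.path
    sha256     = data.anthropic_beta_memory.metadata.content_sha256
    size_bytes = data.anthropic_beta_memory.metadata.content_size_bytes
  }
}
```

Because the lookup uses the ID, the same configuration keeps working if the memory moves to a new path.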



<!-- schema generated by tfplugindocs -->
## Schema

### Required

- `memory_store_id` (String) The ID of the memory store that holds the memory (`memstore_...`).

### Optional

- `betas` (List of String) Values to send in the `anthropic-beta` header, in addition to `agent-memory-2026-07-22` (always sent) and the provider's `betas`.
- `find_one_by` (Attributes) Path and depth filters for finding a single memory (see [below for nested schema](#nestedatt--find_one_by)).
- `memory_id` (String) The ID of the memory to retrieve (`mem_...`).
- `view` (String) Whether a `memory` or `memory_version` in the response includes its `content`. Defaults to `full` on retrieve operations and to `basic` on list, create, and update operations.

  With `full`, list operations return at most 20 items per page.

  Available values: "basic", "full".
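
The optional arguments can be combined as in this sketch, which reads the full text and forwards extra beta values. It assumes the `anthropic` provider is already declared and configured. The variable and output names are hypothetical, and no specific beta values are implied.

```terraform
# Hypothetical inputs: supply your own IDs.
variable "memory_store_id" {
  type = string # memstore_...
}

variable "memory_id" {
  type = string # mem_...
}

# Hypothetical input: sent in addition to agent-memory-2026-07-22
# and the provider's own `betas`.
variable "extra_betas" {
  type    = list(string)
  default = []
}

data "anthropic_beta_memory" "full" {
  memory_store_id = var.memory_store_id
  memory_id       = var.memory_id
  view            = "full" # the default on retrieve, stated here for clarity
  betas           = var.extra_betas
}

# Marked sensitive so the text is redacted in plan and apply output.
output "memory_content" {
  value     = data.anthropic_beta_memory.full.content
  sensitive = true
}
```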

### Read-Only

- `content` (String) The memory's UTF-8 text content, or `null` when the response uses `view=basic`.

The maximum size is 100 kB (102,400 bytes).
- `content_sha256` (String) Lowercase hex SHA-256 digest of the UTF-8 `content` bytes (64 characters). The server applies no normalization, so clients can compute the same hash locally for staleness checks and as the value for a `content_sha256` precondition on update. Always populated, regardless of `view`.
- `content_size_bytes` (Number) The size of the memory's `content` in UTF-8 bytes. It is set regardless of `view`.
- `created_at` (String) When this memory was created, in RFC 3339 format.
- `id` (String) The ID of the memory (`mem_...`).
- `memory_version_id` (String) The ID of the memory version that holds the memory's current content (`memver_...`).

  Memory versions don't have a flag that marks the latest one. Compare their IDs with this field instead.

  See the [memory guide](https://platform.claude.com/docs/en/managed-agents/memory#audit-memory-changes) to learn more about memory versions.
- `path` (String) Hierarchical path of the memory within the store, e.g. `/projects/foo/notes.md`. Always starts with `/`. Paths are case-sensitive and unique within a store. Maximum 1,024 bytes.
- `updated_at` (String) When the memory was last changed, in RFC 3339 format.

  To find out who made the change, look at `created_by` on the memory version that `memory_version_id` references.
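
Because the server hashes the content bytes without normalization, a staleness check can compare `content_sha256` with a locally computed digest, and a version check can compare a known version ID with `memory_version_id`. This is a minimal sketch, assuming the `anthropic` provider is already declared and configured. The local file `notes.md` and the variable and output names are hypothetical.

```terraform
# Hypothetical inputs: supply your own IDs.
variable "memory_store_id" {
  type = string # memstore_...
}

variable "memory_id" {
  type = string # mem_...
}

variable "known_version_id" {
  type = string # memver_..., a version ID recorded earlier
}

data "anthropic_beta_memory" "remote" {
  memory_store_id = var.memory_store_id
  memory_id       = var.memory_id
  view            = "basic" # the hash is populated regardless of view
}

locals {
  # Hypothetical local copy. filesha256 returns a hex SHA-256 of the file's bytes.
  local_sha256 = filesha256("${path.module}/notes.md")
}

# True when the local bytes differ from the stored content.
output "local_copy_differs" {
  value = local.local_sha256 != data.anthropic_beta_memory.remote.content_sha256
}

# True when the known version still holds the current content.
output "known_version_is_current" {
  value = var.known_version_id == data.anthropic_beta_memory.remote.memory_version_id
}
```

The hash comparison is byte for byte, so a changed line ending or trailing newline in the local file also counts as a difference.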

<a id="nestedatt--find_one_by"></a>
### Nested Schema for `find_one_by`

Optional:

- `depth` (Number) How far below `path_prefix` to list. Defaults to `0`, which lists every memory below the prefix.

  Pass `1` to list only the direct children. Deeper memories are then grouped into `memory_prefix` items.
- `path_prefix` (String) Return only memories whose path starts with this prefix, such as `/notes/`. This value appears in request URLs. Do not include secrets or personally identifiable information.

  Omit it to list the whole store. The prefix must end with `/` and matches whole segments, so `/notes/` matches `/notes/todo.md` but not `/notes-archive/todo.md`.
- `view` (String) Whether each memory in the response includes `content`. Defaults to `basic`, which sets it to `null`.

  With `full`, a page holds at most 20 items.

  Available values: "basic", "full".
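
These filters might be used as in the sketch below to locate a memory by path prefix. It assumes the `anthropic` provider is already declared and configured, that `find_one_by` is used in place of `memory_id`, and that the filters match exactly one memory. The variable, data source, and output names are hypothetical.

```terraform
# Hypothetical input: supply your own store ID.
variable "memory_store_id" {
  type = string # memstore_...
}

data "anthropic_beta_memory" "by_prefix" {
  memory_store_id = var.memory_store_id

  # Assumption: replaces memory_id, and only one memory matches.
  find_one_by = {
    path_prefix = "/notes/" # must end with "/"; matches whole segments
    depth       = 1         # direct children of the prefix only
    view        = "basic"   # leave `content` null
  }
}

# The ID stays the same when the path changes, so it is worth recording.
output "found_memory" {
  value = {
    id   = data.anthropic_beta_memory.by_prefix.id
    path = data.anthropic_beta_memory.by_prefix.path
  }
}
```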
