---
# generated by https://github.com/hashicorp/terraform-plugin-docs
page_title: "anthropic_beta_memory_store Data Source - Anthropic"
subcategory: ""
description: |-
  Retrieves a memory_store: a named container for agent memories, scoped to a workspace. Attach a store to a session via resources[] to mount it as a directory the agent can read and write.
---

# anthropic_beta_memory_store (Data Source)

Retrieves a `memory_store`: a named container for agent memories, scoped to a workspace. Attach a store to a session via `resources[]` to mount it as a directory the agent can read and write.
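
A minimal sketch of looking up an existing store and exposing two of its attributes, assuming the Anthropic provider is already configured. The `example` label, the output names, and the store ID are hypothetical placeholders.

```terraform
# Assumes the Anthropic provider is configured elsewhere in this module.
data "anthropic_beta_memory_store" "example" {
  memory_store_id = "memstore_REPLACE_ME" # Hypothetical placeholder: use a real store ID.
}

# Hypothetical output names that expose read-only attributes of the store.
output "memory_store_name" {
  value = data.anthropic_beta_memory_store.example.name
}

output "memory_store_created_at" {
  value = data.anthropic_beta_memory_store.example.created_at
}
```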



<!-- schema generated by tfplugindocs -->
## Schema

### Required

- `memory_store_id` (String) The ID of the memory store to retrieve (`memstore_...`).
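
When the ID comes from a module input, one way to catch a mistyped value early is to check for the `memstore_` prefix. This sketch assumes a configured provider and that the prefix is the only part of the ID format worth checking. The `memory_store_id` variable and the `from_input` label are hypothetical.

```terraform
# Hypothetical input variable that holds the store ID.
variable "memory_store_id" {
  type        = string
  description = "ID of an existing memory store."

  validation {
    # Assumption: only the prefix is checked; the rest of the ID is not validated.
    condition     = can(regex("^memstore_", var.memory_store_id))
    error_message = "The memory store ID must start with \"memstore_\"."
  }
}

data "anthropic_beta_memory_store" "from_input" {
  memory_store_id = var.memory_store_id
}
```

The check confirms only that the value has the expected prefix, not that the store exists.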

### Optional

- `betas` (List of String) Values to send in the `anthropic-beta` header, in addition to `agent-memory-2026-07-22` (always sent) and the provider's `betas`.
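
A sketch of adding extra header values for this lookup only, assuming a configured provider. The `extra_betas` variable, the `with_betas` label, and the store ID are hypothetical, and no real beta names are implied.

```terraform
# Hypothetical input: additional anthropic-beta values, empty by default.
variable "extra_betas" {
  type    = list(string)
  default = []
}

data "anthropic_beta_memory_store" "with_betas" {
  memory_store_id = "memstore_REPLACE_ME" # Hypothetical placeholder.

  # Sent in addition to agent-memory-2026-07-22 and the provider's own betas.
  betas = var.extra_betas
}
```

There is no need to list `agent-memory-2026-07-22` here, since it is always sent.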

### Read-Only

- `archived_at` (String) When the memory store was archived, in RFC 3339 format, or `null` if it hasn't been archived.

  Archiving can't be undone. An archived store can't be attached to new sessions, and you can't update the store or create or update its memories. You can still read and delete its memories, redact their versions, and delete the store.

  See the [memory guide](https://platform.claude.com/docs/en/managed-agents/memory#archive-a-store) to learn more about archiving.
- `created_at` (String) When the memory store was created, in RFC 3339 format.
- `description` (String) Free-text description of what the store contains, up to 1,024 characters. Included in the agent's system prompt when the store is attached, so word it to be useful to the agent. Empty string when unset.
- `id` (String) The ID of the memory store (`memstore_...`).
- `metadata` (Map of String) Key-value pairs for your own use, such as the end user that the store belongs to.

  A store has at most 16 pairs. Keys are 1 to 64 characters long and values at most 512 characters. You can't filter lists by metadata.
- `name` (String) Human-readable name for the store. 1–255 characters. The store's mount-path slug under `/mnt/memory/` is derived from this name.
- `updated_at` (String) When the memory store was last changed, in RFC 3339 format.

  Changing the store's `name`, `description`, or `metadata` updates this timestamp, as does archiving the store. Changes to the store's memories don't.
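
The read-only attributes can be used to guard a configuration. This sketch rejects an archived store (which can't be attached to new sessions) and handles an unset description and a missing metadata key. It assumes a configured provider and Terraform 1.2 or later for `postcondition`. The `active` label, the store ID, the `end_user_id` metadata key, and the output names are hypothetical.

```terraform
data "anthropic_beta_memory_store" "active" {
  memory_store_id = "memstore_REPLACE_ME" # Hypothetical placeholder.

  lifecycle {
    postcondition {
      # archived_at is null until the store has been archived.
      condition     = self.archived_at == null
      error_message = "The memory store is archived and can't be attached to new sessions."
    }
  }
}

locals {
  store = data.anthropic_beta_memory_store.active
}

output "store_description" {
  # An unset description is an empty string, so map it to null.
  value = local.store.description != "" ? local.store.description : null
}

output "store_end_user" {
  # "end_user_id" is a hypothetical key; try() falls back to null if it is absent.
  value = try(local.store.metadata["end_user_id"], null)
}
```

Putting the check in a `postcondition` stops the run when the data source is read, before anything that depends on the store is evaluated.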
