---
# generated by https://github.com/hashicorp/terraform-plugin-docs
page_title: "anthropic_beta_memory_stores Data Source - Anthropic"
subcategory: ""
description: |-
  Lists memory stores, optionally filtered by creation time and archive status.
---

# anthropic_beta_memory_stores (Data Source)

Lists memory stores, optionally filtered by creation time and archive status.

<!-- schema generated by tfplugindocs -->
## Schema

### Optional

- `betas` (List of String) Values to send in the `anthropic-beta` header, in addition to `agent-memory-2026-07-22` (always sent) and the provider's `betas`.
- `created_at_gte` (String) Return only memory stores created at or after this time.
- `created_at_lte` (String) Return only memory stores created at or before this time.
- `include_archived` (Boolean) When `true`, archived stores are included in the results. Defaults to `false` (archived stores are excluded).
- `max_items` (Number) Maximum number of items to fetch. If unset or 0, all items are fetched.
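
As a minimal sketch of how these arguments combine, the following configuration selects stores created in a fixed time window. It assumes the provider is configured elsewhere. The label `first_half` and all values are illustrative.

```terraform
# "first_half" is a hypothetical label; the values are placeholders.
data "anthropic_beta_memory_stores" "first_half" {
  # Both bounds are inclusive.
  created_at_gte = "2026-01-01T00:00:00Z"
  created_at_lte = "2026-06-30T23:59:59Z"

  # Archived stores are excluded unless this is true.
  include_archived = true

  # Fetch at most 100 stores. Omit this or set it to 0 to fetch all of them.
  max_items = 100
}
```

Every argument is optional, so an empty block fetches all stores that aren't archived.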

### Read-Only

- `items` (Attributes List) The memory stores returned by the data source (see [below for nested schema](#nestedatt--items))
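
Because `items` is a list of objects, a `for` expression is one way to reshape it. This sketch assumes the provider is configured elsewhere; the label `active` and the output name `store_names_by_id` are hypothetical.

```terraform
# Hypothetical label. With no arguments, all non-archived stores are fetched.
data "anthropic_beta_memory_stores" "active" {}

# Hypothetical output: maps each store's ID to its human-readable name.
output "store_names_by_id" {
  value = {
    for store in data.anthropic_beta_memory_stores.active.items :
    store.id => store.name
  }
}
```

The map is keyed by `id` because it is unique, and Terraform raises an error if a `for` expression like this one produces duplicate keys.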

<a id="nestedatt--items"></a>
### Nested Schema for `items`

Read-Only:

- `archived_at` (String) When the memory store was archived, in RFC 3339, or `null` if it hasn't been.

  Archiving can't be undone. An archived store can't be attached to new sessions. You can't create or update its memories or update the store. You can still read and delete its memories, redact their versions, and delete the store.

  See the [memory guide](https://platform.claude.com/docs/en/managed-agents/memory#archive-a-store) to learn more about archiving.
- `created_at` (String) When the memory store was created, in RFC 3339.
- `description` (String) Free-text description of what the store contains, up to 1,024 characters. Included in the agent's system prompt when the store is attached, so word it to be useful to the agent. Empty string when unset.
- `id` (String) The unique ID of the memory store (`memstore_...`). Use it to attach the store to a session.
- `metadata` (Map of String) Key-value pairs for your own use, such as the end user that the store belongs to.

  A store has at most 16 pairs. Keys are 1 to 64 characters long and values at most 512 characters. You can't filter lists by metadata.
- `name` (String) Human-readable name for the store, 1 to 255 characters long. The store's mount-path slug under `/mnt/memory/` is derived from this name.
- `updated_at` (String) When the memory store was last changed, in RFC 3339.

  Changing the store's `name`, `description`, or `metadata` updates this timestamp, and so does archiving the store. Changes to the store's memories don't.
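
Since lists can't be filtered by metadata, one workaround is to fetch the stores and filter them in Terraform. The sketch below does that, then uses `archived_at` to separate stores that can still be attached to new sessions from archived ones. It assumes the provider is configured elsewhere; the metadata key `end_user`, the variable, and the label, local, and output names are all hypothetical.

```terraform
# Hypothetical input: the end user whose stores you want.
variable "end_user" {
  type = string
}

# max_items is left unset so the filter below sees every store.
data "anthropic_beta_memory_stores" "all" {
  include_archived = true
}

locals {
  # "end_user" is a hypothetical metadata key. try() falls back to null
  # when a store has no such key, so that store doesn't match.
  user_stores = [
    for store in data.anthropic_beta_memory_stores.all.items : store
    if try(store.metadata["end_user"], null) == var.end_user
  ]
}

# archived_at is null for stores that haven't been archived.
output "attachable_store_ids" {
  value = [for store in local.user_stores : store.id if store.archived_at == null]
}

output "archived_store_ids" {
  value = [for store in local.user_stores : store.id if store.archived_at != null]
}
```

The metadata filter runs after the fetch, so setting `max_items` could drop matching stores before the filter sees them.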
