---
# generated by https://github.com/hashicorp/terraform-plugin-docs
page_title: "anthropic_beta_organization_webhook Data Source - Anthropic"
subcategory: ""
description: |-
  A webhook endpoint that belongs to the organization rather than to one of its workspaces: an HTTPS URL that receives a signed request for each event it subscribes to.
  This data source requires an organization-level credential. The API returns a 404 if Anthropic has not enabled the feature for your organization, or if the org:admin token is tied to a workspace other than the default one.
  The signing secret is not an attribute, so Terraform does not store it. After the endpoint is created, regenerate the secret with the API (POST /v1/organizations/webhooks/{webhook_endpoint_id}/regenerate_signing_secret, using the endpoint's id) and store the value it returns. Deliveries can start as soon as the endpoint is created, but the receiver cannot verify them until the secret is regenerated and stored. Replacing the endpoint creates a new one with a new secret, so regenerate the secret again after each replacement.
---

# anthropic_beta_organization_webhook (Data Source)

A webhook endpoint that belongs to the organization rather than to one of its workspaces: an HTTPS URL that receives a signed request for each event it subscribes to.

This data source requires an organization-level credential. The API returns a 404 if Anthropic has not enabled the feature for your organization, or if the `org:admin` token is tied to a workspace other than the default one.

The signing secret is not an attribute, so Terraform does not store it. After the endpoint is created, regenerate the secret with the API (`POST /v1/organizations/webhooks/{webhook_endpoint_id}/regenerate_signing_secret`, using the endpoint's `id`) and store the value it returns. Deliveries can start as soon as the endpoint is created, but the receiver cannot verify them until the secret is regenerated and stored. Replacing the endpoint creates a new one with a new secret, so regenerate the secret again after each replacement.
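
A minimal sketch of reading an existing endpoint and building the request path used to regenerate its secret. It assumes the provider is already configured with an organization-level credential. The variable name, the output name, and the label `example` are hypothetical.

```terraform
# Hypothetical input: the ID of an endpoint that already exists.
variable "webhook_endpoint_id" {
  type        = string
  description = "ID of the organization webhook endpoint to look up."
}

# Assumes the provider is configured elsewhere with an organization-level credential.
data "anthropic_beta_organization_webhook" "example" {
  webhook_endpoint_id = var.webhook_endpoint_id
}

# Hypothetical output: only the request path. Terraform does not send the request.
output "regenerate_signing_secret_path" {
  value = "/v1/organizations/webhooks/${data.anthropic_beta_organization_webhook.example.id}/regenerate_signing_secret"
}
```

After an apply, `terraform output -raw regenerate_signing_secret_path` prints the path to `POST` to. Sending that request outside Terraform keeps the secret out of the state file.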



<!-- schema generated by tfplugindocs -->
## Schema

### Required

- `webhook_endpoint_id` (String) ID of the webhook endpoint.

### Optional

- `betas` (List of String) Values to send in the `anthropic-beta` header, in addition to `webhooks-2026-10-07` (always sent) and the provider's `betas`.
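
As a sketch, `betas` might be set as follows. The variable name, the label `with_betas`, and the value `example-beta` are hypothetical placeholders; `example-beta` is not a real beta.

```terraform
# Hypothetical input: the ID of an endpoint that already exists.
variable "beta_webhook_endpoint_id" {
  type = string
}

data "anthropic_beta_organization_webhook" "with_betas" {
  webhook_endpoint_id = var.beta_webhook_endpoint_id

  # "example-beta" is a hypothetical value. It is sent in addition to
  # webhooks-2026-10-07 and the provider's betas, so neither is repeated here.
  betas = ["example-beta"]
}
```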

### Read-Only

- `created_at` (String) When the endpoint was created, in RFC 3339 format.
- `description` (String) Notes about the endpoint. An empty string when none were given.
- `disabled_reason` (String) Why Anthropic disabled the endpoint automatically. An empty string when the endpoint is enabled, or when you disabled it.
- `enabled_events` (Set of String) The event types delivered to the endpoint.
- `id` (String) ID of the webhook endpoint.
- `name` (String) A short label for the endpoint. An empty string when none was given.
- `state` (String) Whether deliveries are sent to the endpoint. Terraform does not change `state`. To disable an endpoint, or to enable it again after the API disables it (`disabled_reason` says why), use the API. Available values: `disabled`, `enabled`.
- `updated_at` (String) When the endpoint was last changed, in RFC 3339 format.
- `url` (String, Sensitive) The HTTPS URL that deliveries are sent to.
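
One way to use the read-only attributes is to stop a run when the endpoint is disabled and to expose selected values as outputs. This is a minimal sketch, assuming Terraform 1.2 or later (for `postcondition`). The variable name, the output names, the label `checked`, and the error text are hypothetical.

```terraform
# Hypothetical input: the ID of an endpoint that already exists.
variable "checked_webhook_endpoint_id" {
  type = string
}

data "anthropic_beta_organization_webhook" "checked" {
  webhook_endpoint_id = var.checked_webhook_endpoint_id

  # Assumes Terraform 1.2 or later, which supports postconditions.
  lifecycle {
    postcondition {
      condition = self.state == "enabled"
      # coalesce skips an empty disabled_reason and uses the fallback text instead.
      error_message = "The webhook endpoint is disabled: ${coalesce(self.disabled_reason, "no automatic reason recorded")}."
    }
  }
}

# enabled_events is a set, so sort converts it to an ordered list of strings.
output "webhook_enabled_events" {
  value = sort(data.anthropic_beta_organization_webhook.checked.enabled_events)
}

# url is sensitive, so a root module output that exposes it must be marked sensitive.
output "webhook_url" {
  value     = data.anthropic_beta_organization_webhook.checked.url
  sensitive = true
}
```

The postcondition only reports the problem; the endpoint stays disabled until it is enabled through the API.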
