---
# generated by https://github.com/hashicorp/terraform-plugin-docs
page_title: "anthropic_beta_organization_webhooks Data Source - Anthropic"
subcategory: ""
description: |-
  Lists the organization's webhook endpoints.
---

# anthropic_beta_organization_webhooks (Data Source)

Lists the organization's webhook endpoints.

<!-- schema generated by tfplugindocs -->
## Schema

### Optional

- `betas` (List of String) Values to send in the `anthropic-beta` header, in addition to `webhooks-2026-10-07` (always sent) and the provider's `betas`.
- `max_items` (Number) Maximum number of items to fetch. If unset or 0, all items are fetched.
- `order` (String) Sort order by `created_at`. Defaults to `desc` (newest first). Available values: `asc`, `desc`.
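
A minimal sketch of the optional arguments, assuming the `anthropic` provider is already declared and configured elsewhere in the module. The `oldest` label and the commented-out beta name are hypothetical placeholders.

```terraform
# Assumes the anthropic provider is declared and configured elsewhere.
# "oldest" is a hypothetical label.
data "anthropic_beta_organization_webhooks" "oldest" {
  order     = "asc" # Oldest first, by created_at.
  max_items = 10    # Fetch at most 10 endpoints.

  # Extra anthropic-beta header values. The name below is hypothetical.
  # webhooks-2026-10-07 is always sent, so it does not need to be listed.
  # betas = ["example-beta"]
}
```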

### Read-Only

- `items` (Attributes List) The webhook endpoints returned by the data source (see [below for nested schema](#nestedatt--items)).
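
Because `items` is a list of objects, a `for` expression can extract a single attribute from each endpoint. A minimal sketch, assuming the `anthropic` provider is configured elsewhere; the `all` label and the `webhook_ids` output name are hypothetical.

```terraform
# Assumes the anthropic provider is declared and configured elsewhere.
# With no arguments, all endpoints are fetched, newest first.
data "anthropic_beta_organization_webhooks" "all" {}

# Hypothetical output: the ID of every endpoint, in the order returned.
output "webhook_ids" {
  value = [for w in data.anthropic_beta_organization_webhooks.all.items : w.id]
}
```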

<a id="nestedatt--items"></a>
### Nested Schema for `items`

Read-Only:

- `created_at` (String) When the endpoint was created, in RFC 3339 format.
- `description` (String) Notes about the endpoint. An empty string when none were given.
- `disabled_reason` (String) Why Anthropic disabled the endpoint automatically. An empty string when the endpoint is enabled, or when you disabled it.
- `enabled_events` (Set of String) The event types delivered to the endpoint.
- `id` (String) ID of the webhook endpoint.
- `name` (String) A short label for the endpoint. An empty string when none was given.
- `state` (String) Whether deliveries are sent to the endpoint. Available values: `disabled`, `enabled`.

  Terraform does not change `state`. To disable an endpoint, or to enable it again after the API disables it (`disabled_reason` says why), use the API.
- `updated_at` (String) When the endpoint was last changed, in RFC 3339 format.
- `url` (String, Sensitive) The HTTPS URL that deliveries are sent to.
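
Taken together, `state` and `disabled_reason` distinguish endpoints that Anthropic disabled automatically from those you disabled. The sketch below shows one way to separate them, and how to expose the sensitive `url`. It assumes the `anthropic` provider is configured elsewhere; the `audit` label and all output names are hypothetical.

```terraform
# Assumes the anthropic provider is declared and configured elsewhere.
# The "audit" label and the output names are hypothetical.
data "anthropic_beta_organization_webhooks" "audit" {}

# Endpoints disabled automatically, as a map of ID to reason.
output "auto_disabled_webhooks" {
  value = {
    for w in data.anthropic_beta_organization_webhooks.audit.items :
    w.id => w.disabled_reason
    if w.state == "disabled" && w.disabled_reason != ""
  }
}

# IDs of endpoints you disabled: disabled, with an empty reason.
output "manually_disabled_webhooks" {
  value = [
    for w in data.anthropic_beta_organization_webhooks.audit.items :
    w.id
    if w.state == "disabled" && w.disabled_reason == ""
  ]
}

# Map of ID to delivery URL, marked sensitive because url is sensitive.
output "webhook_urls" {
  value = {
    for w in data.anthropic_beta_organization_webhooks.audit.items :
    w.id => w.url
  }
  sensitive = true
}
```

Terraform rejects a root module output that contains a sensitive value unless the output sets `sensitive = true`. The maps are keyed by `id` rather than `name` because `name` can be an empty string.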
