---
# generated by https://github.com/hashicorp/terraform-plugin-docs
page_title: "anthropic_beta_plugin_marketplace Data Source - Anthropic"
subcategory: ""
description: |-
  
---

# anthropic_beta_plugin_marketplace (Data Source)

Reads a single plugin marketplace by its ID.

<!-- schema generated by tfplugindocs -->
## Schema

### Required

- `marketplace_id` (String) ID of the plugin marketplace (prefixed `marketplace_`).
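
A minimal sketch of a lookup by ID, assuming the Anthropic provider is already configured with credentials that can read the marketplace. The variable, the `example` label, and the output name are hypothetical; the validation rule only checks the documented `marketplace_` prefix.

```terraform
# Hypothetical input variable holding the ID to look up.
variable "marketplace_id" {
  type = string

  validation {
    # Reject values that lack the documented prefix before any API call is made.
    condition     = can(regex("^marketplace_", var.marketplace_id))
    error_message = "The ID must be prefixed with \"marketplace_\"."
  }
}

# Assumes the provider is configured elsewhere in this module.
data "anthropic_beta_plugin_marketplace" "example" {
  marketplace_id = var.marketplace_id
}

# Hypothetical output exposing one of the read-only attributes.
output "marketplace_name" {
  value = data.anthropic_beta_plugin_marketplace.example.name
}
```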

### Optional

- `betas` (List of String) Values to send in the `anthropic-beta` header, in addition to the provider's `betas`.
- `organization_id` (String) Organization to read, given as the organization's UUID or its `org_`-prefixed ID. A `read:org_audit` or `read:compliance_org_data` key created for all of a parent organization's linked organizations may pass a child organization of that parent to read it instead of the organization the key was created in. A value in neither format returns a 400; an organization that is not a child of the key's parent, or in which the Plugins API is not available, returns a 404. Any other key may pass only its own organization's ID; passing another organization's ID returns a 404. A key with no organization of its own must always pass `organization_id`.
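
The optional arguments might be wired up as in the following sketch, assuming the provider is configured with a key that is allowed to read the target organization. All variable names and the `child` label are hypothetical, and the format check is an assumed approximation of what the API accepts.

```terraform
# Hypothetical input variables.
variable "marketplace_id" {
  type = string
}

variable "organization_id" {
  type    = string
  default = null # null leaves the argument unset

  validation {
    # Assumed approximation of the accepted formats: an org_-prefixed ID or a UUID.
    condition = var.organization_id == null || can(regex(
      "^(?:org_.+|[0-9a-fA-F]{8}(?:-[0-9a-fA-F]{4}){3}-[0-9a-fA-F]{12})$",
      var.organization_id
    ))
    error_message = "The value must be a UUID or an ID prefixed with \"org_\"."
  }
}

variable "extra_betas" {
  type    = list(string)
  default = null # null sends only the provider's own betas
}

data "anthropic_beta_plugin_marketplace" "child" {
  marketplace_id  = var.marketplace_id
  organization_id = var.organization_id
  betas           = var.extra_betas
}
```

Defaulting both variables to `null` lets the same configuration work with or without them, because Terraform treats a `null` argument as omitted.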

### Read-Only

- `created_at` (String) When the plugin marketplace was created, as an RFC 3339 timestamp.
- `default_installation_preference` (String) For an organization plugin marketplace, the organization-wide setting applied to every Plugin in it that has no setting of its own. Null for a member's personal plugin marketplace. One of `required`, `auto_install`, `available`, `not_available`; a value this API does not yet name is returned as stored.
Available values: "auto_install", "available", "not_available", "required".
- `id` (String) ID of the plugin marketplace (prefixed `marketplace_`).
- `last_sync_ended_at` (String) When the most recently finished synchronization attempt ended, whatever its outcome, as an RFC 3339 timestamp. For a repository plugin marketplace on which no synchronization has run yet, this is the time it was created. Null for a plugin marketplace that is not synchronized from a repository.
- `last_sync_read_sha` (String) The commit read by the last synchronization attempt that reached the repository, whether or not its content was then accepted (see `sync_status`). An attempt that ends in `failed_auth` or `failed_transient` leaves it unchanged. Null until an attempt has first read the repository, and for a plugin marketplace that is not synchronized from a repository.
- `name` (String) Name of the plugin marketplace, fixed for its lifetime.
- `owner` (Attributes) The organization, or the member whose personal plugin marketplace it is. (see [below for nested schema](#nestedatt--owner))
- `source` (String) Where the plugin marketplace's Plugins come from: `manual` when they are uploaded; `github`, `gitlab` or `public_git` when they are synchronized from the Git repository the owner connected, in which case nothing can be uploaded; `directory` for Anthropic's own catalog, which this API does not list. A value this API does not yet name is returned as stored.
Available values: "directory", "github", "gitlab", "manual", "public_git".
- `sync_status` (String) Outcome of the plugin marketplace's most recent synchronization: one of `success`, `in_progress`, `failed_content`, `failed_transient`, `failed_auth`, `failed_limits`; a value this API does not yet name is returned as stored. Null until a synchronization is first attempted, and therefore always null for a `manual` plugin marketplace.
Available values: "failed_auth", "failed_content", "failed_limits", "failed_transient", "in_progress", "success".

<a id="nestedatt--owner"></a>
### Nested Schema for `owner`

Read-Only:

- `organization` (Attributes) The plugin marketplace is owned by the organization. (see [below for nested schema](#nestedatt--owner--organization))
- `user` (Attributes) The plugin marketplace is one member's personal plugin marketplace. (see [below for nested schema](#nestedatt--owner--user))

<a id="nestedatt--owner--organization"></a>
### Nested Schema for `owner.organization`


<a id="nestedatt--owner--user"></a>
### Nested Schema for `owner.user`

Read-Only:

- `user_id` (String) The member's User ID.
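
A sketch of telling the two kinds of owner apart, using `owner.user`, which describes the member whose personal plugin marketplace it is. The variable, the `owned` label, the local, and the output names are hypothetical.

```terraform
# Hypothetical input variable.
variable "marketplace_id" {
  type = string
}

data "anthropic_beta_plugin_marketplace" "owned" {
  marketplace_id = var.marketplace_id
}

locals {
  owner = data.anthropic_beta_plugin_marketplace.owned.owner
}

# owner.user.user_id is the member's User ID for a member's personal plugin marketplace.
output "is_personal_marketplace" {
  value = try(local.owner.user.user_id, null) != null
}

# try() falls back to null when there is no user_id to read.
output "owner_user_id" {
  value = try(local.owner.user.user_id, null)
}
```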
