---
# generated by https://github.com/hashicorp/terraform-plugin-docs
page_title: "anthropic_beta_plugin_marketplaces Data Source - Anthropic"
subcategory: ""
description: |-
  Lists plugin marketplaces, optionally filtered by owner type and source.
---

# anthropic_beta_plugin_marketplaces (Data Source)

Lists plugin marketplaces, optionally filtered by owner type and source.

<!-- schema generated by tfplugindocs -->
## Schema

### Optional

- `betas` (List of String) Values to send in the `anthropic-beta` header, in addition to the provider's `betas`.
- `max_items` (Number) Maximum number of items to fetch. If unset or 0, all items are fetched.
- `organization_id` (String) The organization to read, given as its UUID or its `org_`-prefixed ID. A `read:org_audit` or `read:compliance_org_data` key created for all of a parent organization's linked organizations may pass a child organization of that parent, which is then read instead of the organization the key was created in. A value that is neither a UUID nor an `org_`-prefixed ID returns a 400; an organization that is not a child of the key's parent, or where the Plugins API is not available, returns a 404. Any other key may pass only its own organization's ID; any other organization returns a 404. A key with no organization of its own must always pass `organization_id`.
- `owner_type` (String) Return only plugin marketplaces with this kind of owner: `organization` for the organization's plugin marketplaces, `user` for members' personal plugin marketplaces.
Available values: "organization", "user".
- `source` (String) Return only plugin marketplaces with this `source`: `manual` for those whose Plugins are uploaded; `github`, `gitlab` or `public_git` for those synchronized from a Git repository. `directory` (Anthropic's catalog) is never listed here.
Available values: "directory", "github", "gitlab", "manual", "public_git".
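
A minimal sketch of combining these filters, assuming the `anthropic` provider is already configured elsewhere. The variable name `child_organization_id`, the label `org_github`, and the limit of 50 are illustrative choices.

```terraform
# Hypothetical variable: a child organization's UUID or org_-prefixed ID.
# Null leaves organization_id unset, which does not work for a key
# that has no organization of its own.
variable "child_organization_id" {
  type    = string
  default = null
}

# Organization-owned marketplaces synchronized from GitHub.
data "anthropic_beta_plugin_marketplaces" "org_github" {
  organization_id = var.child_organization_id
  owner_type      = "organization"
  source          = "github"
  max_items       = 50 # illustrative cap; omit or set to 0 to fetch everything
}
```

Terraform treats an argument set to `null` as omitted, so the same block can serve both an ordinary key and a parent-level audit key.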

### Read-Only

- `items` (Attributes List) The plugin marketplaces returned by the data source. (see [below for nested schema](#nestedatt--items))
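
One way to consume `items` is to turn the list into a map, sketched here assuming a configured provider and unique `id` values. The label `all` and the output name are illustrative.

```terraform
# No filters and no max_items: fetch every marketplace the API lists.
data "anthropic_beta_plugin_marketplaces" "all" {}

# Hypothetical output: marketplace ID => marketplace name.
# Assumes each id appears once; a duplicate key would be an error.
output "marketplace_names_by_id" {
  value = {
    for m in data.anthropic_beta_plugin_marketplaces.all.items : m.id => m.name
  }
}
```

Keying by `id` rather than by list index keeps lookups stable if the order of `items` changes between reads.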

<a id="nestedatt--items"></a>
### Nested Schema for `items`

Read-Only:

- `created_at` (String) When the plugin marketplace was created, as an RFC 3339 timestamp.
- `default_installation_preference` (String) For an organization plugin marketplace, the organization-wide setting applied to every Plugin in it that has no setting of its own. Null for a member's personal plugin marketplace. One of `required`, `auto_install`, `available`, `not_available`; a value this API does not yet name is returned as stored.
Available values: "auto_install", "available", "not_available", "required".
- `id` (String) The plugin marketplace's ID, prefixed `marketplace_`.
- `last_sync_ended_at` (String) When the most recently finished synchronization attempt ended, whatever its outcome, as an RFC 3339 timestamp. For a repository plugin marketplace on which no synchronization has run yet, this is its creation time. Null for a plugin marketplace that is not synchronized from a repository.
- `last_sync_read_sha` (String) The commit read by the last synchronization attempt that reached the repository, whether or not its content was then accepted (see `sync_status`). An attempt that ends in `failed_auth` or `failed_transient` leaves it unchanged. Null until an attempt has first read the repository, and for a plugin marketplace that is not synchronized from a repository.
- `name` (String) The plugin marketplace's name, fixed for its lifetime.
- `owner` (Attributes) The organization, or the member whose personal plugin marketplace it is. (see [below for nested schema](#nestedatt--items--owner))
- `source` (String) Where the plugin marketplace's Plugins come from: `manual` when they are uploaded; `github`, `gitlab` or `public_git` when they are synchronized from the Git repository the owner connected, in which case nothing can be uploaded. `directory` is Anthropic's own catalog, which this API does not list. A value this API does not yet name is returned as stored.
Available values: "directory", "github", "gitlab", "manual", "public_git".
- `sync_status` (String) Outcome of the plugin marketplace's most recent synchronization: one of `success`, `in_progress`, `failed_content`, `failed_transient`, `failed_auth`, `failed_limits`; a value this API does not yet name is returned as stored. Null until a synchronization is first attempted, and therefore always null for a `manual` plugin marketplace.
Available values: "failed_auth", "failed_content", "failed_limits", "failed_transient", "in_progress", "success".
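
Several of these attributes can be null, so expressions over them need a guard. The sketch below assumes Terraform 1.3 or later (for `startswith`) and a configured provider; the label `org` and the output names are illustrative, and treating every `failed_` prefix as a failure is an assumption based on the current status names.

```terraform
data "anthropic_beta_plugin_marketplaces" "org" {
  owner_type = "organization"
}

# Hypothetical output: marketplaces whose latest synchronization failed.
output "failed_syncs" {
  value = [
    for m in data.anthropic_beta_plugin_marketplaces.org.items : {
      id       = m.id
      status   = m.sync_status
      ended_at = m.last_sync_ended_at
      read_sha = m.last_sync_read_sha # not updated by failed_auth or failed_transient
    }
    # coalesce replaces a null status (for example, a manual marketplace) with a
    # placeholder; assumes failure statuses keep the "failed_" prefix.
    if startswith(coalesce(m.sync_status, "none"), "failed_")
  ]
}

# Hypothetical output: marketplace names grouped by default installation preference.
output "names_by_default_preference" {
  value = {
    for m in data.anthropic_beta_plugin_marketplaces.org.items :
    m.default_installation_preference => m.name... # "..." collects values per key
    if m.default_installation_preference != null
  }
}
```

Because values the API does not yet name are returned as stored, matching on a prefix and grouping by the returned value avoids hard-coding the full list of statuses or preferences.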

<a id="nestedatt--items--owner"></a>
### Nested Schema for `items.owner`

Read-Only:

- `organization` (Attributes) The organization owns the plugin marketplace. (see [below for nested schema](#nestedatt--items--owner--organization))
- `user` (Attributes) The plugin marketplace is one member's personal plugin marketplace. (see [below for nested schema](#nestedatt--items--owner--user))

<a id="nestedatt--items--owner--organization"></a>
### Nested Schema for `items.owner.organization`


<a id="nestedatt--items--owner--user"></a>
### Nested Schema for `items.owner.user`

Read-Only:

- `user_id` (String) The member's User ID.
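
The `owner_type` argument can be used to separate personal marketplaces from organization ones. The labels `personal` and `organization` and the output names are illustrative.

```terraform
# Members' personal plugin marketplaces.
data "anthropic_beta_plugin_marketplaces" "personal" {
  owner_type = "user"
}

# The organization's plugin marketplaces.
data "anthropic_beta_plugin_marketplaces" "organization" {
  owner_type = "organization"
}

# Hypothetical output: member user_id => IDs of that member's personal marketplaces.
output "personal_marketplaces_by_user" {
  value = {
    for m in data.anthropic_beta_plugin_marketplaces.personal.items :
    m.owner.user.user_id => m.id...
  }
}

# Hypothetical output: IDs of the organization-owned marketplaces.
output "organization_marketplace_ids" {
  value = [
    for m in data.anthropic_beta_plugin_marketplaces.organization.items : m.id
  ]
}
```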
