---
# generated by https://github.com/hashicorp/terraform-plugin-docs
page_title: "anthropic_beta_rbac_group Data Source - Anthropic"
subcategory: ""
description: |-
  
---

# anthropic_beta_rbac_group (Data Source)

<!-- schema generated by tfplugindocs -->
## Schema

### Required

- `rbac_group_id` (String) ID of the RBAC Group.
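
A minimal sketch of a lookup by ID, assuming the Anthropic provider is already installed and configured elsewhere in the module. The variable `rbac_group_id`, the label `example`, and the output name are hypothetical and chosen only for illustration.

```terraform
# Assumption: the Anthropic provider is configured elsewhere in this module.

# Hypothetical variable holding the ID of an existing RBAC Group.
variable "rbac_group_id" {
  type        = string
  description = "ID of the RBAC Group to look up."
}

# "example" is a hypothetical label; rbac_group_id is the only required argument.
data "anthropic_beta_rbac_group" "example" {
  rbac_group_id = var.rbac_group_id
}

# Hypothetical output exposing one of the read-only attributes.
output "rbac_group_name" {
  value = data.anthropic_beta_rbac_group.example.name
}
```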

### Read-Only

- `created_at` (String) RFC 3339 timestamp of when the RBAC Group was created.
- `id` (String) ID of the RBAC Group.
- `name` (String) Name of the RBAC Group. Uniqueness is not enforced, so multiple groups can share the same name.
- `role_ids` (List of String) RBAC Role IDs attached to this RBAC Group. Role attachment is managed in the admin settings and is read-only on this API. `null` means role data was temporarily unavailable, whereas an empty list means no roles are attached; retry the read on `null` to get the actual list.
- `source_type` (String) How the RBAC Group was created: `"direct"` for groups created directly (for example, in the organization's admin settings), `"scim"` for groups provisioned by the identity provider. Available values: `"direct"`, `"scim"`.
- `updated_at` (String) RFC 3339 timestamp of when the RBAC Group was last updated.
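
One possible way to consume these attributes is sketched here: a postcondition stops the run when `role_ids` is `null`, so missing role data is not mistaken for a group with no roles. The sketch assumes Terraform 1.2 or later (for `postcondition`), a provider configured elsewhere in the module, and that the provider surfaces unavailable role data as a Terraform `null`. The variable `checked_group_id`, the label `checked`, and the output names are hypothetical.

```terraform
# Assumptions: Terraform 1.2+, the Anthropic provider is configured elsewhere,
# and unavailable role data appears as a Terraform null.

# Hypothetical variable holding the ID of an existing RBAC Group.
variable "checked_group_id" {
  type        = string
  description = "ID of the RBAC Group to inspect."
}

# "checked" is a hypothetical label.
data "anthropic_beta_rbac_group" "checked" {
  rbac_group_id = var.checked_group_id

  lifecycle {
    # Fail when role data is null; an empty list passes this check.
    postcondition {
      condition     = self.role_ids != null
      error_message = "Role data was temporarily unavailable. Retry the operation."
    }
  }
}

# Hypothetical output: number of attached roles (0 for an empty list).
output "role_count" {
  value = length(data.anthropic_beta_rbac_group.checked.role_ids)
}

# Hypothetical output: true when the identity provider provisioned the group.
output "is_scim_provisioned" {
  value = data.anthropic_beta_rbac_group.checked.source_type == "scim"
}

# Hypothetical output: date portion of the RFC 3339 update timestamp.
output "last_updated_date" {
  value = formatdate("YYYY-MM-DD", data.anthropic_beta_rbac_group.checked.updated_at)
}
```

Failing on `null` is deliberate in this sketch: substituting an empty list would hide the difference between "no roles attached" and "role data unavailable".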
