---
# generated by https://github.com/hashicorp/terraform-plugin-docs
page_title: "anthropic_beta_rbac_groups Data Source - Anthropic"
subcategory: ""
description: |-
  Lists RBAC Groups.
---

# anthropic_beta_rbac_groups (Data Source)

Lists RBAC Groups.

<!-- schema generated by tfplugindocs -->
## Schema

### Optional

- `max_items` (Number) Maximum number of items to fetch. If unset or 0, all items are fetched.
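
A minimal sketch of both fetch modes, assuming the `anthropic` provider is already configured elsewhere in the module. The block labels `all` and `capped` and the limit of `10` are hypothetical values chosen for illustration.

```terraform
# Assumption: the provider is configured elsewhere in this module.

# max_items is unset, so every RBAC Group is fetched.
# The label "all" is hypothetical.
data "anthropic_beta_rbac_groups" "all" {}

# Fetch at most 10 RBAC Groups.
# The label "capped" and the limit are hypothetical.
data "anthropic_beta_rbac_groups" "capped" {
  max_items = 10
}
```

The schema does not state the order of results, so avoid relying on which groups a capped read returns.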

### Read-Only

- `items` (Attributes List) The RBAC Groups returned by the data source (see [below for nested schema](#nestedatt--items)).
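
Because `items` is a list of objects, it can be read with ordinary Terraform list expressions. The following sketch assumes a configured provider; the label `all` and the output names are hypothetical.

```terraform
# Assumption: the provider is configured elsewhere; "all" is a hypothetical label.
data "anthropic_beta_rbac_groups" "all" {}

# Hypothetical output: the number of groups returned.
output "rbac_group_count" {
  value = length(data.anthropic_beta_rbac_groups.all.items)
}

# Hypothetical output: a splat expression collects the id of every group.
output "rbac_group_ids" {
  value = data.anthropic_beta_rbac_groups.all.items[*].id
}
```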

<a id="nestedatt--items"></a>
### Nested Schema for `items`

Read-Only:

- `created_at` (String) RFC 3339 timestamp of when the RBAC Group was created.
- `id` (String) ID of the RBAC Group.
- `name` (String) Name of the RBAC Group. Uniqueness is not enforced, so several groups may share a name.
- `role_ids` (List of String) IDs of the RBAC Roles attached to this RBAC Group. Role attachment is managed in the admin settings and is read-only on this API. A `null` value means role data was temporarily unavailable and is not the same as an empty list; retry to get the actual value.
- `source_type` (String) How the RBAC Group was created: `"direct"` for groups created directly (for example, in the organization's admin settings), `"scim"` for groups provisioned by the identity provider. Available values: `"direct"`, `"scim"`.
- `updated_at` (String) RFC 3339 timestamp of when the RBAC Group was last updated.
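
One possible way to handle the caveats on `name`, `role_ids`, and `source_type` is sketched here. It assumes a configured provider and Terraform 1.2 or later (for `postcondition`); the label `all` and the local value names are hypothetical.

```terraform
# Assumptions: the provider is configured elsewhere, Terraform >= 1.2,
# and the label "all" and all local names are hypothetical.
data "anthropic_beta_rbac_groups" "all" {
  lifecycle {
    # Fail the run if any role_ids is null (role data temporarily unavailable).
    postcondition {
      condition     = alltrue([for g in self.items : g.role_ids != null])
      error_message = "Role data was temporarily unavailable for at least one RBAC Group. Retry the run."
    }
  }
}

locals {
  groups = data.anthropic_beta_rbac_groups.all.items

  # Names may repeat, so "..." groups IDs into a list per name
  # instead of failing on a duplicate key.
  group_ids_by_name = { for g in local.groups : g.name => g.id... }

  # IDs of groups provisioned by the identity provider.
  scim_group_ids = [for g in local.groups : g.id if g.source_type == "scim"]

  # IDs of groups with no roles attached. The postcondition has
  # already rejected null values, so length() receives a list.
  group_ids_without_roles = [for g in local.groups : g.id if length(g.role_ids) == 0]
}
```

Failing on `null` rather than defaulting it to `[]` keeps a temporary outage from being mistaken for a group that has no roles.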
