---
# generated by https://github.com/hashicorp/terraform-plugin-docs
page_title: "anthropic_beta_rbac_role Data Source - Anthropic"
subcategory: ""
description: |-
  
---

# anthropic_beta_rbac_role (Data Source)

Reads an existing RBAC Role by its ID.

<!-- schema generated by tfplugindocs -->
## Schema

### Required

- `rbac_role_id` (String) ID of the RBAC Role to look up.
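
A minimal sketch of a lookup that sets the one required argument. It assumes the Anthropic provider is already declared in `required_providers` and configured elsewhere in the module. The variable name and the `example` label are hypothetical.

```terraform
# Assumption: the Anthropic provider is declared and configured elsewhere.

# Hypothetical input variable that supplies the role ID at plan time.
variable "rbac_role_id" {
  type        = string
  description = "ID of the RBAC Role to look up."
}

# "example" is a hypothetical local label for this data source.
data "anthropic_beta_rbac_role" "example" {
  rbac_role_id = var.rbac_role_id
}
```

Passing the ID through a variable keeps organization-specific values out of the module source.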

### Read-Only

- `created_at` (String) RFC 3339 datetime string indicating when the RBAC Role was created.
- `display_name` (String) Name of the RBAC Role. For a built-in role, this is Anthropic's name for the access that the role grants. Anthropic may change this name, so store the role's `id` when you need a lasting reference.
- `id` (String) ID of the RBAC Role.
- `source` (Attributes) Whether the RBAC Role is built-in or custom. More values of `type` may be added, so do not treat every role that is not `built_in` as `custom`. (see [below for nested schema](#nestedatt--source))
- `updated_at` (String) RFC 3339 datetime string indicating when the RBAC Role was last updated.
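
The sketch below shows one way to consume these attributes: `id` serves as the stable reference, while `display_name` and the timestamps are used only for human-readable output. It assumes the Anthropic provider is configured elsewhere. The variable, the `example` label, and the output names are hypothetical.

```terraform
# Assumption: the Anthropic provider is declared and configured elsewhere.

# Hypothetical input variable that supplies the role ID.
variable "rbac_role_id" {
  type = string
}

# "example" is a hypothetical local label.
data "anthropic_beta_rbac_role" "example" {
  rbac_role_id = var.rbac_role_id
}

# Hypothetical output: the stable reference for other modules to depend on.
output "role_id" {
  value = data.anthropic_beta_rbac_role.example.id
}

# Hypothetical output: display-only details, since the name may change.
output "role_summary" {
  value = {
    name = data.anthropic_beta_rbac_role.example.display_name
    # formatdate takes an RFC 3339 timestamp; this format keeps only the date.
    created_on = formatdate("YYYY-MM-DD", data.anthropic_beta_rbac_role.example.created_at)
    updated_on = formatdate("YYYY-MM-DD", data.anthropic_beta_rbac_role.example.updated_at)
  }
}
```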

<a id="nestedatt--source"></a>
### Nested Schema for `source`

Read-Only:

- `built_in` (Attributes) Anthropic provisions the RBAC Role, and the organization's administrators cannot change or delete it. (see [below for nested schema](#nestedatt--source--built_in))
- `custom` (Attributes) The organization's administrators can change and delete the RBAC Role. (see [below for nested schema](#nestedatt--source--custom))

<a id="nestedatt--source--built_in"></a>
### Nested Schema for `source.built_in`

This object has no documented attributes.


<a id="nestedatt--source--custom"></a>
### Nested Schema for `source.custom`

This object has no documented attributes.
