---
# generated by https://github.com/hashicorp/terraform-plugin-docs
page_title: "anthropic_beta_rbac_role_permissions Data Source - Anthropic"
subcategory: ""
description: |-
  
---

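# anthropic_beta_rbac_role_permissions (Data Source)

Lists the permissions granted to an RBAC role. Each item pairs an `action` with the `resource` it applies to.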

<!-- schema generated by tfplugindocs -->
## Schema

### Required

- `rbac_role_id` (String) ID of the RBAC Role.

### Optional

- `max_items` (Number) Maximum number of items to fetch. If unset or 0, all items are fetched.
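
A minimal sketch of how these two arguments might be set, assuming the provider is already configured with credentials that can read roles. The variable `rbac_role_id`, the label `example`, the output name, and the limit of 100 are illustrative choices.

```terraform
# Hypothetical input: the ID of the role to inspect.
variable "rbac_role_id" {
  type        = string
  description = "ID of the RBAC role whose permissions are listed."
}

data "anthropic_beta_rbac_role_permissions" "example" {
  rbac_role_id = var.rbac_role_id

  # Illustrative limit. Omit it (or set 0) to fetch all items.
  max_items = 100
}

# Hypothetical output: the action of each returned item.
output "role_actions" {
  value = [for p in data.anthropic_beta_rbac_role_permissions.example.items : p.action]
}
```

A limit can leave some of the role's permissions out of `items`, so leaving `max_items` unset is likely the safer choice when auditing access.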

### Read-Only

- `items` (Attributes List) The role's permissions, one item per permission. (see [below for nested schema](#nestedatt--items))

<a id="nestedatt--items"></a>
### Nested Schema for `items`

Read-Only:

- `action` (String) Action the permission grants on the resource.

The vocabulary follows the resource: an `organization` grant carries a
product-feature entitlement (for example `chat`), an admin-panel
permission entitlement (`permission_*`), or a blanket capability-access
mode — `capability_access_all` grants every product-feature entitlement
except `inference_hooks_inspection`, which a role holds only through its
own row, and `capability_access_all_ga` grants the subset of those for
stable features as it stands at permission-check time; neither mode grants
model-access entitlements. A consumer enumerating a role's per-feature grants should
treat a blanket row as granting every product-feature entitlement it
covers, or it will under-report the role's effective access. A `connector_tool` grant carries
a tool-access action (`use` or `always_allow`); a `connector_scope` grant
carries the scope action `grant` (the role may receive the named OAuth
scope when tokens are minted for the connector); `connector` and
`all_connectors` grants carry a tool-access action, the scope action, or
an authentication-method action (`interactive` or `managed`).
- `resource` (Attributes) What the permission applies to.

A tagged union: `type` names the kind of resource and determines which
identifier fields are present. (see [below for nested schema](#nestedatt--items--resource))
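
The blanket-mode rule for `organization` grants can be sketched as follows. The data source does not return a feature catalog, so `product_features` and `stable_features` are hypothetical inputs you would maintain yourself.

```terraform
variable "rbac_role_id" {
  type = string
}

# Hypothetical input: every product-feature entitlement you track.
variable "product_features" {
  type = set(string)
}

# Hypothetical input: the features currently considered stable.
variable "stable_features" {
  type = set(string)
}

data "anthropic_beta_rbac_role_permissions" "example" {
  rbac_role_id = var.rbac_role_id
}

locals {
  # Keep only grants that carry an organization_id.
  org_actions = [
    for p in data.anthropic_beta_rbac_role_permissions.example.items :
    p.action if try(p.resource.organization.organization_id, null) != null
  ]

  has_all    = contains(local.org_actions, "capability_access_all")
  has_all_ga = contains(local.org_actions, "capability_access_all_ga")

  # Keep a feature if it has its own row or a blanket row covers it.
  # Blanket rows never cover inference_hooks_inspection.
  effective_features = sort([
    for f in var.product_features : f
    if contains(local.org_actions, f) || (
      f != "inference_hooks_inspection" &&
      (local.has_all || (local.has_all_ga && contains(var.stable_features, f)))
    )
  ])
}

output "effective_features" {
  value = local.effective_features
}
```

Because the stable subset is evaluated at permission-check time, a static `stable_features` list is only an approximation and can drift from what the server enforces.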

<a id="nestedatt--items--resource"></a>
### Nested Schema for `items.resource`

Read-Only:

- `all_connectors` (Attributes) The permission applies to all connectors. (see [below for nested schema](#nestedatt--items--resource--all_connectors))
- `connector` (Attributes) The permission applies to a single connector. (see [below for nested schema](#nestedatt--items--resource--connector))
- `connector_scope` (Attributes) The permission applies to one OAuth scope of a connector. (see [below for nested schema](#nestedatt--items--resource--connector_scope))
- `connector_tool` (Attributes) The permission applies to one tool of a connector. (see [below for nested schema](#nestedatt--items--resource--connector_tool))
- `organization` (Attributes) The permission applies to an organization. (see [below for nested schema](#nestedatt--items--resource--organization))

<a id="nestedatt--items--resource--all_connectors"></a>
### Nested Schema for `items.resource.all_connectors`

This variant has no attributes.


<a id="nestedatt--items--resource--connector"></a>
### Nested Schema for `items.resource.connector`

Read-Only:

- `connector_id` (String) ID of the connector the permission applies to.


<a id="nestedatt--items--resource--connector_scope"></a>
### Nested Schema for `items.resource.connector_scope`

Read-Only:

- `connector_id` (String) ID of the connector the permission applies to.
- `scope` (String) OAuth scope the permission names. The role may receive this scope when
  tokens are minted for the connector.

  Subject to the same encoding rule as `tool_name`: a scope that contains
  characters outside `[a-zA-Z0-9_-]` (or collides with a reserved form)
  appears server-encoded in a stable `{prefix}_{32-hex}` form. OAuth
  scopes routinely contain `:` and `/`, so most appear encoded.
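
A sketch of listing scope grants per connector. The output name is illustrative.

```terraform
variable "rbac_role_id" {
  type = string
}

data "anthropic_beta_rbac_role_permissions" "example" {
  rbac_role_id = var.rbac_role_id
}

# Group scope values by connector ID; "..." collects values that share a key.
# Keep only grants that carry a connector_scope connector_id.
output "scopes_by_connector" {
  value = {
    for p in data.anthropic_beta_rbac_role_permissions.example.items :
    p.resource.connector_scope.connector_id => p.resource.connector_scope.scope...
    if try(p.resource.connector_scope.connector_id, null) != null
  }
}
```

A raw scope string containing `:` or `/` will not equal its encoded value. Since the encoding is stable, comparing against previously returned values should be more reliable. This output also omits scope access granted through `connector` or `all_connectors` rows.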


<a id="nestedatt--items--resource--connector_tool"></a>
### Nested Schema for `items.resource.connector_tool`

Read-Only:

- `connector_id` (String) ID of the connector the permission applies to.
- `tool_name` (String) Published name of the connector tool the permission applies to.

  When the published name contains characters outside `[a-zA-Z0-9_-]` (or
  collides with a reserved form), the server encodes it into a stable
  `{prefix}_{32-hex}` form: a shortened, readable prefix of the name plus
  a hash. The published name cannot be recovered from the encoded form.
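
The schema has no flag that marks a name as encoded, but the `{prefix}_{32-hex}` shape suggests a heuristic. In this sketch, the regular expression follows that shape and the `likely_encoded` field is the example's own.

```terraform
variable "rbac_role_id" {
  type = string
}

data "anthropic_beta_rbac_role_permissions" "example" {
  rbac_role_id = var.rbac_role_id
}

# Keep only grants that carry a tool_name.
output "tool_grants" {
  value = [
    for p in data.anthropic_beta_rbac_role_permissions.example.items : {
      connector_id = p.resource.connector_tool.connector_id
      tool_name    = p.resource.connector_tool.tool_name
      action       = p.action

      # Heuristic: name ends in "_" plus 32 hex digits.
      # regex() raises an error on no match, which can() turns into false.
      likely_encoded = can(regex("_[0-9a-fA-F]{32}$", p.resource.connector_tool.tool_name))
    } if try(p.resource.connector_tool.tool_name, null) != null
  ]
}
```

The check only flags names that look encoded; it cannot restore the published name.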


<a id="nestedatt--items--resource--organization"></a>
### Nested Schema for `items.resource.organization`

Read-Only:

- `organization_id` (String) UUID of the organization the permission applies to.
