---
# generated by https://github.com/hashicorp/terraform-plugin-docs
page_title: "anthropic_beta_rbac_roles Data Source - Anthropic"
subcategory: ""
description: |-
  
---

# anthropic_beta_rbac_roles (Data Source)





<!-- schema generated by tfplugindocs -->
## Schema

### Optional

- `max_items` (Number) Maximum number of items to fetch. If unset or 0, all items are fetched.
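
A minimal sketch of the two ways to use `max_items`, assuming the provider is already configured elsewhere. The labels `all` and `limited`, the limit of 10, and the output name are hypothetical.

```terraform
# Assumption: the provider is configured elsewhere in this module.

# max_items is unset, so every role is fetched ("all" is a hypothetical label).
data "anthropic_beta_rbac_roles" "all" {}

# Fetch at most 10 roles ("limited" and the value 10 are hypothetical).
data "anthropic_beta_rbac_roles" "limited" {
  max_items = 10
}

# Hypothetical output: the number of roles returned by the unlimited query.
output "role_count" {
  value = length(data.anthropic_beta_rbac_roles.all.items)
}
```

A limit can omit roles, so leaving `max_items` unset is likely the safer choice when the configuration needs to find a specific role.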

### Read-Only

- `items` (Attributes List) The RBAC Roles returned by the data source. (see [below for nested schema](#nestedatt--items))

<a id="nestedatt--items"></a>
### Nested Schema for `items`

Read-Only:

- `created_at` (String) RFC 3339 datetime string indicating when the RBAC Role was created.
- `display_name` (String) Name of the RBAC Role. For a built-in role, this is Anthropic's name for the access that the role grants. Anthropic may change this name, so store the role's `id` when you need a lasting reference.
- `id` (String) ID of the RBAC Role.
- `source` (Attributes) Whether the RBAC Role is built-in or custom. More values of `type` may be added, so do not treat every role that is not `built_in` as `custom`. (see [below for nested schema](#nestedatt--items--source))
- `updated_at` (String) RFC 3339 datetime string indicating when the RBAC Role was last updated.
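
Because `display_name` can change, one possible pattern is to index the roles by `id` and read the current name on demand. This sketch assumes a configured provider and that each `id` is unique; the `all`, `role_id`, `roles_by_id`, and `role_display_name` names are hypothetical.

```terraform
# Assumption: the provider is configured elsewhere in this module.
data "anthropic_beta_rbac_roles" "all" {}

# Hypothetical input holding the stored, lasting reference to a role.
variable "role_id" {
  type        = string
  description = "ID of the RBAC Role to look up."
}

locals {
  # Map of role ID to role object. Assumes each id is unique.
  roles_by_id = {
    for role in data.anthropic_beta_rbac_roles.all.items : role.id => role
  }
}

# Resolve the current display name from the stored ID.
output "role_display_name" {
  value = local.roles_by_id[var.role_id].display_name
}
```

Indexing the map directly raises an error when no role has the given ID, which surfaces a stale reference instead of hiding it.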

<a id="nestedatt--items--source"></a>
### Nested Schema for `items.source`

Read-Only:

- `built_in` (Attributes) Anthropic provisions the RBAC Role, and the organization's administrators cannot change or delete it. (see [below for nested schema](#nestedatt--items--source--built_in))
- `custom` (Attributes) The organization's administrators can change and delete the RBAC Role. (see [below for nested schema](#nestedatt--items--source--custom))

<a id="nestedatt--items--source--built_in"></a>
### Nested Schema for `items.source.built_in`


<a id="nestedatt--items--source--custom"></a>
### Nested Schema for `items.source.custom`
