---
# generated by https://github.com/hashicorp/terraform-plugin-docs
page_title: "anthropic_beta_skill Data Source - Anthropic"
subcategory: ""
description: |-
  
---

# anthropic_beta_skill (Data Source)





<!-- schema generated by tfplugindocs -->
## Schema

### Optional

- `betas` (List of String) Values to send in the `anthropic-beta` header, in addition to the provider's `betas`.
- `find_one_by` (Attributes) (see [below for nested schema](#nestedatt--find_one_by))
- `skill_id` (String) Unique identifier for the skill. The format and length of IDs may change over time.
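
A minimal sketch of a lookup by `skill_id`, assuming the Anthropic provider is already configured in the module. The variable names `skill_id` and `extra_betas` and the label `by_id` are hypothetical, and no specific beta value is assumed.

```terraform
# Hypothetical input: the ID of the skill to read.
variable "skill_id" {
  type = string
}

# Hypothetical input: extra values for the `anthropic-beta` header.
variable "extra_betas" {
  type    = list(string)
  default = []
}

# Assumes the Anthropic provider is configured elsewhere in this module.
data "anthropic_beta_skill" "by_id" {
  skill_id = var.skill_id

  # Sent in addition to the provider-level `betas`.
  betas = var.extra_betas
}
```

Because the ID format may change, the variable has no validation rule on its prefix or length and is passed through as an opaque string.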

### Read-Only

- `created_at` (String) ISO 8601 timestamp of when the skill was created.
- `display_name` (String) Human-readable, single-line label for the Skill. Maximum 255 characters. Always set: derived from the SKILL.md frontmatter `name` when omitted at creation. Not unique.
- `id` (String) Unique identifier for the skill. The format and length of IDs may change over time.
- `latest_version_id` (String) ID of the newest Skill Version, which is what `latest` references resolve to. Always set, because a Skill holds at least one version.
- `source` (Attributes) Where the Skill comes from (see [below for nested schema](#nestedatt--source)).

  Possible values of its `type` attribute:
  * `"custom"`: authored by the platform user; private to their workspace
  * `"anthropic"`: published by Anthropic; shared and read-only
  * `"anthropic_example"`: Anthropic-published sample Skill
  * `"plugin"`: resolved from an installed plugin
- `updated_at` (String) ISO 8601 timestamp of when the skill was last updated.
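
One way to consume the read-only attributes is to expose them as an output. This sketch assumes the Anthropic provider is already configured; the names `reported_skill_id`, `reported`, and `skill_summary` are hypothetical.

```terraform
# Hypothetical input: the ID of the skill to report on.
variable "reported_skill_id" {
  type = string
}

# Assumes the Anthropic provider is configured elsewhere in this module.
data "anthropic_beta_skill" "reported" {
  skill_id = var.reported_skill_id
}

# Hypothetical output collecting the computed attributes into one object.
output "skill_summary" {
  value = {
    id                = data.anthropic_beta_skill.reported.id
    display_name      = data.anthropic_beta_skill.reported.display_name
    latest_version_id = data.anthropic_beta_skill.reported.latest_version_id
    source_type       = data.anthropic_beta_skill.reported.source.type
    created_at        = data.anthropic_beta_skill.reported.created_at
    updated_at        = data.anthropic_beta_skill.reported.updated_at
  }
}
```

Since `display_name` is not unique, `id` is the safer value to use as a map key or cross-module reference.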

<a id="nestedatt--find_one_by"></a>
### Nested Schema for `find_one_by`

Optional:

- `source` (String) Filter skills by source.

  If provided, only skills from the specified source will be returned:
  * `"custom"`: only return user-created skills
  * `"anthropic"`: only return Anthropic-created skills
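
A minimal sketch of a lookup by filter instead of by ID, assuming the Anthropic provider is already configured. The names `only_custom` and `custom_skill_id` are hypothetical. The sketch also assumes that exactly one skill matches the filter; the schema does not state what happens with zero or several matches.

```terraform
# Assumes the Anthropic provider is configured elsewhere in this module.
data "anthropic_beta_skill" "only_custom" {
  # Nested attribute, so it is assigned with `=` rather than written as a block.
  # Assumption: the workspace holds exactly one user-created skill.
  find_one_by = {
    source = "custom"
  }
}

# Hypothetical output exposing the ID of the matched skill.
output "custom_skill_id" {
  value = data.anthropic_beta_skill.only_custom.id
}
```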


<a id="nestedatt--source"></a>
### Nested Schema for `source`

Read-Only:

- `type` (String) Where the Skill comes from.

  Possible values:
  * `"custom"`: authored by the platform user; private to their workspace
  * `"anthropic"`: published by Anthropic; shared and read-only
  * `"anthropic_example"`: Anthropic-published sample Skill
  * `"plugin"`: resolved from an installed plugin

  Available values: `"custom"`, `"anthropic"`, `"anthropic_example"`, `"plugin"`.
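
The `type` attribute can be used to reject skills from unexpected sources. This sketch assumes Terraform 1.2 or later (for `postcondition`) and an already configured Anthropic provider; the names `checked_skill_id` and `checked` and the allowed list are hypothetical.

```terraform
# Hypothetical input: the ID of the skill to check.
variable "checked_skill_id" {
  type = string
}

# Assumes the Anthropic provider is configured elsewhere in this module.
data "anthropic_beta_skill" "checked" {
  skill_id = var.checked_skill_id

  lifecycle {
    # Evaluated after the data source is read; `self` is the result.
    # Hypothetical policy: accept only user-authored or Anthropic-published skills.
    postcondition {
      condition     = contains(["custom", "anthropic"], self.source.type)
      error_message = "The skill must have source type \"custom\" or \"anthropic\"."
    }
  }
}
```

A `postcondition` is used rather than a `precondition` because `source.type` is only known once the skill has been read.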
