---
# generated by https://github.com/hashicorp/terraform-plugin-docs
page_title: "anthropic_beta_skills Data Source - Anthropic"
subcategory: ""
description: |-
  
---

# anthropic_beta_skills (Data Source)





<!-- schema generated by tfplugindocs -->
## Schema

### Optional

- `betas` (List of String) Values to send in the `anthropic-beta` header, in addition to the provider's `betas`.
- `max_items` (Number) Maximum number of items to fetch. If unset or 0, all items are fetched.
- `source` (String) Filter skills by source.

  If provided, only skills from the specified source will be returned:
  * `"custom"`: only return user-created skills
  * `"anthropic"`: only return Anthropic-created skills
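
The optional arguments above might be combined as in this minimal sketch. It assumes the `anthropic` provider is already configured elsewhere in the module. The label `custom_skills`, the variable `extra_betas`, and the limit of 50 are hypothetical choices made for illustration.

```terraform
# Hypothetical variable: extra `anthropic-beta` header values for this lookup.
variable "extra_betas" {
  type    = list(string)
  default = []
}

# Assumes the `anthropic` provider is configured elsewhere.
# The label "custom_skills" is hypothetical.
data "anthropic_beta_skills" "custom_skills" {
  source    = "custom"        # only user-created skills
  max_items = 50              # illustrative cap; omit or set to 0 to fetch all items
  betas     = var.extra_betas # sent in addition to the provider's `betas`
}
```

Because `betas` adds to the provider-level list, it should only need values that the provider does not already send.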

### Read-Only

- `items` (Attributes List) The skills returned by the data source (see [below for nested schema](#nestedatt--items)).

<a id="nestedatt--items"></a>
### Nested Schema for `items`

Read-Only:

- `created_at` (String) ISO 8601 timestamp of when the skill was created.
- `display_name` (String) Human-readable, single-line label for the Skill. Maximum 255 characters. Always set: derived from the SKILL.md frontmatter `name` when omitted at creation. Not unique.
- `id` (String) Unique identifier for the skill.

  The format and length of IDs may change over time.
- `latest_version_id` (String) ID of the newest Skill Version, which is what `latest` references resolve to. Always set, because a Skill holds at least one version.
- `source` (Attributes) Where the Skill comes from (see [below for nested schema](#nestedatt--items--source)).

  Possible values of its `type` attribute:
  * `"custom"`: authored by the platform user; private to their workspace
  * `"anthropic"`: published by Anthropic; shared and read-only
  * `"anthropic_example"`: Anthropic-published sample Skill
  * `"plugin"`: resolved from an installed plugin
- `updated_at` (String) ISO 8601 timestamp of when the skill was last updated.
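
Since `id` is unique and `display_name` is not, the two attributes need different handling when used as map keys. The sketch below shows one way to do this, assuming a configured `anthropic` provider. The label `all_skills` and the local and output names are hypothetical.

```terraform
# Assumes the `anthropic` provider is configured elsewhere.
# The label "all_skills" and the names below are hypothetical.
data "anthropic_beta_skills" "all_skills" {}

locals {
  # `id` is unique, so it can serve directly as a map key.
  skills_by_id = {
    for skill in data.anthropic_beta_skills.all_skills.items : skill.id => skill
  }

  # `display_name` may repeat, so `...` groups all matching IDs into a list per name.
  skill_ids_by_name = {
    for skill in data.anthropic_beta_skills.all_skills.items : skill.display_name => skill.id...
  }
}

# Map of skill ID to the ID of its newest version.
output "latest_version_ids" {
  value = { for id, skill in local.skills_by_id : id => skill.latest_version_id }
}

# Map of display name to the IDs of every skill that uses it.
output "skill_ids_by_name" {
  value = local.skill_ids_by_name
}
```

Without the `...` grouping symbol, Terraform reports a duplicate key error as soon as two skills share a `display_name`.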

<a id="nestedatt--items--source"></a>
### Nested Schema for `items.source`

Read-Only:

- `type` (String) Where the Skill comes from.

  Possible values:
  * `"custom"`: authored by the platform user; private to their workspace
  * `"anthropic"`: published by Anthropic; shared and read-only
  * `"anthropic_example"`: Anthropic-published sample Skill
  * `"plugin"`: resolved from an installed plugin
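
The `source` argument documents only `"custom"` and `"anthropic"`, while `items.source.type` has four values. One possible way to select the returned items by any of those values is to filter on `type` after fetching, as in this sketch. It assumes a configured `anthropic` provider. The label `unfiltered` and the output names are hypothetical.

```terraform
# Assumes the `anthropic` provider is configured elsewhere.
# Names here are hypothetical.
data "anthropic_beta_skills" "unfiltered" {}

# IDs of skills resolved from an installed plugin.
output "plugin_skill_ids" {
  value = [
    for skill in data.anthropic_beta_skills.unfiltered.items : skill.id
    if skill.source.type == "plugin"
  ]
}

# Skill IDs grouped by source type; types with no skills are absent from the map.
output "skill_ids_by_source_type" {
  value = {
    for skill in data.anthropic_beta_skills.unfiltered.items : skill.source.type => skill.id...
  }
}
```

Each item's `source` is an object, so the comparison uses `skill.source.type` and not `skill.source`.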
