---
# generated by https://github.com/hashicorp/terraform-plugin-docs
page_title: "anthropic_beta_telemetry_destination Data Source - Anthropic"
subcategory: ""
description: |-
  An OpenTelemetry destination: an OTLP/HTTP endpoint, the request headers sent with every delivery to it, what the exported spans contain, and which workspaces it covers. A destination belongs to an organization. A workspace's spans go to every enabled destination that covers it.
---

# anthropic_beta_telemetry_destination (Data Source)

An OpenTelemetry destination: an OTLP/HTTP endpoint, the request headers sent with every delivery to it, what the exported spans contain, and which workspaces it covers. A destination belongs to an organization. A workspace's spans go to every enabled destination that covers it.
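
## Example Usage

A minimal sketch that looks up an existing destination by ID and exposes two of its attributes. It assumes the Anthropic provider is already declared and configured in the module. The `destination_id` variable, the `example` label, and the output names are hypothetical.

```terraform
# Hypothetical input variable: the ID of a destination that already exists.
variable "destination_id" {
  type        = string
  description = "ID of the destination (tdst_...)."
}

# Assumes the provider is declared and configured elsewhere in the module.
data "anthropic_beta_telemetry_destination" "example" {
  destination_id = var.destination_id
}

# Base OTLP/HTTP URL, exactly as registered.
output "telemetry_endpoint_url" {
  value = data.anthropic_beta_telemetry_destination.example.endpoint_url
}

# Null when no display name was set.
output "telemetry_display_name" {
  value = data.anthropic_beta_telemetry_destination.example.display_name
}
```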



<!-- schema generated by tfplugindocs -->
## Schema

### Required

- `destination_id` (String) ID of the destination (`tdst_...`).

### Optional

- `betas` (List of String) Values to send in the `anthropic-beta` header, in addition to the provider's `betas`.
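
A minimal sketch of sending extra `anthropic-beta` values for this lookup only. It assumes the provider is already configured. Both variables are hypothetical, and the beta values are left to the caller because this page does not list them.

```terraform
# Hypothetical input variables.
variable "destination_id" {
  type = string
}

variable "extra_betas" {
  type        = list(string)
  description = "Additional anthropic-beta header values."
}

data "anthropic_beta_telemetry_destination" "example" {
  destination_id = var.destination_id

  # Sent in addition to the provider's own betas, not instead of them.
  betas = var.extra_betas
}
```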

### Read-Only

- `created_at` (String) Time the destination was created.
- `delivery_health` (Attributes) The most recent delivery results for this destination. (see [below for nested schema](#nestedatt--delivery_health))
- `display_name` (String) Human-readable name for the destination, or `null` if none was set.
- `endpoint_url` (String) The base URL of the destination's OTLP/HTTP endpoint, exactly as registered.

  The API appends the per-signal path, such as `/v1/traces`, on delivery, unless `traces.endpoint_url` is set.
- `header_names` (List of String) Names of the registered request headers. Header values are write-only and are never returned.
- `id` (String) ID of the destination (`tdst_...`).
- `state` (Attributes) Whether the destination receives deliveries. (see [below for nested schema](#nestedatt--state))

  Terraform does not change `state`. To re-enable a destination after the API disables it, use the Console or the API. Running `terraform apply -replace` also produces an enabled destination, but it deletes the old destination first, so export stops if the API refuses the new one.
- `traces` (Attributes) The destination's settings for the traces it receives. (see [below for nested schema](#nestedatt--traces))
- `updated_at` (String) Time of the last change to the destination's configuration or state. Changes to `delivery_health` don't affect it.

  An update that sets a header value always changes `updated_at`, even when the value is the same as before. Adding or removing a single workspace on the destination's list doesn't change `updated_at`, but an update that changes the list does.
- `workspaces` (Attributes) Which of the organization's workspaces the destination covers. (see [below for nested schema](#nestedatt--workspaces))
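
Because header values are write-only, a configuration can check that a header is registered but not what it contains. A minimal sketch using a postcondition (Terraform 1.2 or later), assuming the provider is configured. The variable and the choice of `authorization` as the expected header are hypothetical.

```terraform
# Hypothetical input variable.
variable "destination_id" {
  type = string
}

data "anthropic_beta_telemetry_destination" "example" {
  destination_id = var.destination_id

  lifecycle {
    postcondition {
      # "authorization" is a hypothetical expected header name.
      # Names are lowercased because HTTP header names are case-insensitive,
      # and coalesce treats a null list as an empty one.
      condition = contains(
        [for name in coalesce(self.header_names, []) : lower(name)],
        "authorization",
      )
      error_message = "The destination has no Authorization header registered."
    }
  }
}
```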

<a id="nestedatt--delivery_health"></a>
### Nested Schema for `delivery_health`

Read-Only:

- `traces` (Attributes) The most recent results of span deliveries to this destination. (see [below for nested schema](#nestedatt--delivery_health--traces))

<a id="nestedatt--delivery_health--traces"></a>
### Nested Schema for `delivery_health.traces`

Read-Only:

- `last_error` (String) A message that describes the most recent failed delivery to the destination, or `null` if no delivery has failed yet.

  Examples are `temporary DNS failure`, `TLS failure`, `timeout`, `connection failure`, `invalid address`, `HTTP error (status 503)`, and `redirect (status 301)`. The message is `invalid address` both for a hostname that doesn't exist and for an address that isn't publicly routable. It never contains the endpoint's response body, a header value, a network address, or TLS details.

  `last_error` and `last_error_at` always change together. A later successful delivery doesn't clear them. If `last_success_at` is later than `last_error_at`, a delivery has succeeded since this failure.

  See the [OpenTelemetry export guide](https://platform.claude.com/docs/en/manage-claude/opentelemetry/api#delivery-errors) to learn the likely cause of each error.
- `last_error_at` (String) Time of the failure that `last_error` describes, or `null` if no delivery has failed yet. Changes together with `last_error`.
- `last_success_at` (String) Time of the most recent successful delivery to the destination, or `null` if no delivery has succeeded yet.
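
Since a successful delivery doesn't clear `last_error`, a non-null error alone doesn't mean the destination is still failing. A minimal sketch that compares the two timestamps with `timecmp` (Terraform 1.3 or later), assuming the provider is configured and the timestamps are RFC 3339 strings. The variable, local, and output names are hypothetical.

```terraform
# Hypothetical input variable.
variable "destination_id" {
  type = string
}

data "anthropic_beta_telemetry_destination" "example" {
  destination_id = var.destination_id
}

locals {
  destination = data.anthropic_beta_telemetry_destination.example

  # try() yields null if delivery_health or traces is itself null.
  last_error      = try(local.destination.delivery_health.traces.last_error, null)
  last_error_at   = try(local.destination.delivery_health.traces.last_error_at, null)
  last_success_at = try(local.destination.delivery_health.traces.last_success_at, null)

  # Assumption: timestamps are RFC 3339, which timecmp requires.
  # No failure yet: nothing unresolved. A failure and no success: unresolved.
  # Otherwise, unresolved unless the success is strictly later than the failure.
  unresolved_failure = (
    local.last_error_at == null ? false : (
      local.last_success_at == null ? true :
      timecmp(local.last_success_at, local.last_error_at) <= 0
    )
  )
}

# The error message only while no delivery has succeeded since the failure.
output "unresolved_delivery_error" {
  value = local.unresolved_failure ? local.last_error : null
}
```

The result reflects delivery health at the time Terraform reads the data source, so it is a snapshot rather than a monitor.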



<a id="nestedatt--state"></a>
### Nested Schema for `state`

Read-Only:

- `disabled` (Attributes) (see [below for nested schema](#nestedatt--state--disabled))
- `enabled` (Attributes) (see [below for nested schema](#nestedatt--state--enabled))
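
A minimal sketch that warns when the destination is not enabled, using a `check` block (Terraform 1.5 or later). It assumes the provider is configured and that only the attribute matching the current state is non-null. The variable and check names are hypothetical.

```terraform
# Hypothetical input variable.
variable "destination_id" {
  type = string
}

data "anthropic_beta_telemetry_destination" "example" {
  destination_id = var.destination_id
}

check "destination_enabled" {
  assert {
    # Assumption: state.enabled is null while the destination is disabled.
    condition     = data.anthropic_beta_telemetry_destination.example.state.enabled != null
    error_message = "The destination is disabled. Re-enable it in the Console or the API."
  }
}
```

A failed `check` assertion produces a warning rather than an error, so it doesn't block the rest of the plan.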

<a id="nestedatt--state--disabled"></a>
### Nested Schema for `state.disabled`

Read-Only:

- `reason` (Attributes) Whether a caller or the API disabled the destination and, if the API did, why. (see [below for nested schema](#nestedatt--state--disabled--reason))

<a id="nestedatt--state--disabled--reason"></a>
### Nested Schema for `state.disabled.reason`

Read-Only:

- `caller` (Attributes) (see [below for nested schema](#nestedatt--state--disabled--reason--caller))
- `invalid_address` (Attributes) (see [below for nested schema](#nestedatt--state--disabled--reason--invalid_address))
- `redirect` (Attributes) (see [below for nested schema](#nestedatt--state--disabled--reason--redirect))
- `sustained_failure` (Attributes) (see [below for nested schema](#nestedatt--state--disabled--reason--sustained_failure))
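
The reason is expressed by which attribute is set, not by a string. A minimal sketch that turns it into a name, assuming the provider is configured and that at most one of the four attributes is non-null. The variable, local, and output names are hypothetical.

```terraform
# Hypothetical input variable.
variable "destination_id" {
  type = string
}

data "anthropic_beta_telemetry_destination" "example" {
  destination_id = var.destination_id
}

locals {
  # try() yields null when state.disabled is null.
  reason = try(data.anthropic_beta_telemetry_destination.example.state.disabled.reason, null)
}

output "disabled_reason" {
  # Assumption: at most one attribute is non-null. one() returns that name,
  # returns null for an empty list, and raises an error for more than one.
  value = local.reason == null ? null : one([
    for name, detail in local.reason : name if detail != null
  ])
}
```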

<a id="nestedatt--state--disabled--reason--caller"></a>
### Nested Schema for `state.disabled.reason.caller`


<a id="nestedatt--state--disabled--reason--invalid_address"></a>
### Nested Schema for `state.disabled.reason.invalid_address`


<a id="nestedatt--state--disabled--reason--redirect"></a>
### Nested Schema for `state.disabled.reason.redirect`


<a id="nestedatt--state--disabled--reason--sustained_failure"></a>
### Nested Schema for `state.disabled.reason.sustained_failure`




<a id="nestedatt--state--enabled"></a>
### Nested Schema for `state.enabled`



<a id="nestedatt--traces"></a>
### Nested Schema for `traces`

Read-Only:

- `content_mode` (String) What the exported spans contain. Available values: `metadata_only`, `content`.
- `enabled` (Boolean) Whether the destination receives traces. A destination whose `enabled` is false keeps its other settings.
- `endpoint_url` (String) The full URL that the API posts traces to, exactly as registered, or `null` if the destination doesn't have one.

  When it is `null`, the API posts traces to the destination's `endpoint_url` with `/v1/traces` appended.
- `max_content_bytes` (Number) The maximum number of content bytes that one exported span can contain, or `null` if only the API's maximum applies.

  Content means model prompts and responses, and tool inputs and outputs. The API shortens longer content to this size before it delivers the span. A destination whose `content_mode` is `metadata_only` keeps this value, but the limit applies only once `content_mode` is `content`.
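
The URL fallback and the content limit can be combined into the settings that take effect for traces. A minimal sketch, assuming the provider is configured, `traces` is non-null, and the base `endpoint_url` has no trailing slash. The variable, local, and output names are hypothetical.

```terraform
# Hypothetical input variable.
variable "destination_id" {
  type = string
}

data "anthropic_beta_telemetry_destination" "example" {
  destination_id = var.destination_id
}

locals {
  destination = data.anthropic_beta_telemetry_destination.example

  # Spans carry content only when traces are enabled and the mode is "content".
  exports_content = (
    local.destination.traces.enabled &&
    local.destination.traces.content_mode == "content"
  )
}

output "effective_traces_url" {
  # Prefer traces.endpoint_url; otherwise append the traces path to the base URL.
  # Assumption: the base URL has no trailing slash.
  value = coalesce(
    local.destination.traces.endpoint_url,
    "${local.destination.endpoint_url}/v1/traces",
  )
}

output "content_limit" {
  value = {
    exports_content = local.exports_content
    # Null when content is not exported or only the API's maximum applies.
    max_bytes = local.exports_content ? local.destination.traces.max_content_bytes : null
  }
}
```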


<a id="nestedatt--workspaces"></a>
### Nested Schema for `workspaces`

Read-Only:

- `all` (Attributes) (see [below for nested schema](#nestedatt--workspaces--all))
- `exclude` (Attributes) (see [below for nested schema](#nestedatt--workspaces--exclude))
- `include` (Attributes) (see [below for nested schema](#nestedatt--workspaces--include))

<a id="nestedatt--workspaces--all"></a>
### Nested Schema for `workspaces.all`


<a id="nestedatt--workspaces--exclude"></a>
### Nested Schema for `workspaces.exclude`


<a id="nestedatt--workspaces--include"></a>
### Nested Schema for `workspaces.include`
