---
# generated by https://github.com/hashicorp/terraform-plugin-docs
page_title: "anthropic_beta_telemetry_destinations Data Source - Anthropic"
subcategory: ""
description: |-
  
---

# anthropic_beta_telemetry_destinations (Data Source)





<!-- schema generated by tfplugindocs -->
## Schema

### Optional

- `betas` (List of String) Values to send in the `anthropic-beta` header, in addition to the provider's `betas`.
- `max_items` (Number) Maximum number of items to fetch. If unset or 0, all items are fetched.
- `workspace_ids` (List of String) Return only the destinations that cover at least one of these workspaces (`wrkspc_...`).

Send at most 100 IDs, as `workspace_ids[]`. A destination covers a workspace when its `workspaces.type` is `all`, when its `include` list has the workspace, or when its `exclude` list doesn't have it. Destinations in either state can match. An ID that isn't the ID of one of the organization's workspaces doesn't match any destination, not even one whose type is `all`.
An empty list matches nothing.
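
A minimal sketch of filtering by workspace, assuming the `anthropic` provider is already configured. The variable, data source label, and output names are hypothetical.

```terraform
# Hypothetical input: the workspace IDs (`wrkspc_...`) to filter on.
variable "workspace_ids" {
  type = list(string)

  validation {
    # An empty list matches nothing, and at most 100 IDs are accepted.
    condition     = length(var.workspace_ids) > 0 && length(var.workspace_ids) <= 100
    error_message = "Provide between 1 and 100 workspace IDs."
  }
}

# Assumes the provider is configured elsewhere; "filtered" is a hypothetical label.
data "anthropic_beta_telemetry_destinations" "filtered" {
  workspace_ids = var.workspace_ids
  max_items     = 50 # Omit or set to 0 to fetch all items.
}

# IDs of the destinations that cover at least one of the given workspaces.
output "covering_destination_ids" {
  value = [for d in data.anthropic_beta_telemetry_destinations.filtered.items : d.id]
}
```

The validation block turns an accidentally empty list into an error instead of a silently empty result.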

### Read-Only

- `items` (Attributes List) The telemetry destinations returned by the data source. (see [below for nested schema](#nestedatt--items))

<a id="nestedatt--items"></a>
### Nested Schema for `items`

Read-Only:

- `created_at` (String) Time the destination was created.
- `delivery_health` (Attributes) The most recent delivery results for this destination. (see [below for nested schema](#nestedatt--items--delivery_health))
- `display_name` (String) Human-readable name for the destination, or `null` if none was set.
- `endpoint_url` (String) The base URL of the destination's OTLP/HTTP endpoint, exactly as registered.

  The API appends the per-signal path, such as `/v1/traces`, on delivery, unless `traces.endpoint_url` is set.
- `header_names` (List of String) Names of the registered request headers. Header values are write-only and are never returned.
- `id` (String) The unique ID of the destination (`tdst_...`).
- `state` (Attributes) Whether the destination receives deliveries.

  Terraform does not change `state`. To re-enable a destination after the API disables it, use the Console or the API. If Terraform manages the destination as a resource, `terraform apply -replace` also produces an enabled destination, but it deletes the old one first, so export stops if the API refuses the new one. (see [below for nested schema](#nestedatt--items--state))
- `traces` (Attributes) The destination's settings for the traces it receives. (see [below for nested schema](#nestedatt--items--traces))
- `updated_at` (String) Time of the last change to the destination's configuration or state. Changes to `delivery_health` don't change it.

  An update that sets a header value always changes `updated_at`, even when the value is the same as before. Adding or removing a single workspace on the destination's list doesn't change it, but an update that changes the list does.
- `workspaces` (Attributes) Which of the organization's workspaces the destination covers. (see [below for nested schema](#nestedatt--items--workspaces))
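
One way to summarize `items` is a map keyed by `id`. This is a sketch that assumes a configured provider; the data source label, output name, and map keys are hypothetical.

```terraform
# No arguments: fetch all destinations. "inventory" is a hypothetical label.
data "anthropic_beta_telemetry_destinations" "inventory" {}

output "destination_inventory" {
  value = {
    for d in data.anthropic_beta_telemetry_destinations.inventory.items :
    d.id => {
      # display_name can be null, so fall back to the ID.
      name     = coalesce(d.display_name, d.id)
      endpoint = d.endpoint_url
      # Only the names are available; header values are never returned.
      headers = d.header_names
    }
  }
}
```

Keying on `id` rather than `display_name` avoids null keys.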

<a id="nestedatt--items--delivery_health"></a>
### Nested Schema for `items.delivery_health`

Read-Only:

- `traces` (Attributes) The most recent results of span deliveries to this destination. (see [below for nested schema](#nestedatt--items--delivery_health--traces))

<a id="nestedatt--items--delivery_health--traces"></a>
### Nested Schema for `items.delivery_health.traces`

Read-Only:

- `last_error` (String) A message that describes the most recent failed delivery to the destination, or `null` if no delivery has failed yet.

  Examples are `temporary DNS failure`, `TLS failure`, `timeout`, `connection failure`, `invalid address`, `HTTP error (status 503)`, and `redirect (status 301)`. The message is `invalid address` both for a hostname that doesn't exist and for an address that isn't publicly routable. It never contains the endpoint's response body, a header value, a network address, or TLS details.

  `last_error` and `last_error_at` always change together. A later successful delivery doesn't clear them. If `last_success_at` is later than `last_error_at`, a delivery has succeeded since this failure.

  See the [OpenTelemetry export guide](https://platform.claude.com/docs/en/manage-claude/opentelemetry/api#delivery-errors) to learn the likely cause of each error.
- `last_error_at` (String) Time of the failure that `last_error` describes, or `null` if no delivery has failed yet. Changes together with `last_error`.
- `last_success_at` (String) Time of the most recent successful delivery to the destination, or `null` if no delivery has succeeded yet.
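
Because a success doesn't clear `last_error`, a non-null error alone doesn't show that deliveries are still failing. The sketch below compares the two timestamps instead. It assumes that they are RFC 3339 strings (the format Terraform's `timecmp` function expects) and that `delivery_health.traces` is never null. The labels and names are hypothetical.

```terraform
# "health" is a hypothetical label.
data "anthropic_beta_telemetry_destinations" "health" {}

locals {
  # Assumption: delivery_health.traces is set on every item.
  trace_health = {
    for d in data.anthropic_beta_telemetry_destinations.health.items :
    d.id => d.delivery_health.traces
  }
}

# Destinations with no success recorded after their most recent failure.
output "failing_destinations" {
  value = {
    for id, h in local.trace_health : id => h.last_error
    if(
      h.last_error_at == null ? false : (
        # Failed at least once and never succeeded.
        h.last_success_at == null ? true :
        # Assumption: RFC 3339 timestamps. timecmp returns 1 only when the success is later.
        timecmp(h.last_success_at, h.last_error_at) <= 0
      )
    )
  }
}
```

The nested conditionals handle the null cases first, so the `timecmp` result is used only when both timestamps are set.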



<a id="nestedatt--items--state"></a>
### Nested Schema for `items.state`

Read-Only:

- `disabled` (Attributes) (see [below for nested schema](#nestedatt--items--state--disabled))
- `enabled` (Attributes) (see [below for nested schema](#nestedatt--items--state--enabled))

<a id="nestedatt--items--state--disabled"></a>
### Nested Schema for `items.state.disabled`

Read-Only:

- `reason` (Attributes) Whether a caller or the API disabled the destination and, if the API did, why. (see [below for nested schema](#nestedatt--items--state--disabled--reason))

<a id="nestedatt--items--state--disabled--reason"></a>
### Nested Schema for `items.state.disabled.reason`

Read-Only:

- `caller` (Attributes) (see [below for nested schema](#nestedatt--items--state--disabled--reason--caller))
- `invalid_address` (Attributes) (see [below for nested schema](#nestedatt--items--state--disabled--reason--invalid_address))
- `redirect` (Attributes) (see [below for nested schema](#nestedatt--items--state--disabled--reason--redirect))
- `sustained_failure` (Attributes) (see [below for nested schema](#nestedatt--items--state--disabled--reason--sustained_failure))
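
A sketch that reports why each disabled destination was disabled. It assumes that `state.disabled` is null for enabled destinations and that at most one `reason` attribute is non-null at a time; the schema suggests this but doesn't state it. The label and output name are hypothetical.

```terraform
# "states" is a hypothetical label.
data "anthropic_beta_telemetry_destinations" "states" {}

output "disabled_destination_reasons" {
  value = {
    for d in data.anthropic_beta_telemetry_destinations.states.items :
    # Assumption: at most one reason is non-null; one() raises an error if there are more.
    d.id => one([
      for name, detail in d.state.disabled.reason : name if detail != null
    ])
    # Assumption: state.disabled is null when the destination is enabled.
    if d.state.disabled != null
  }
}
```

Under those assumptions, each value is `caller`, `invalid_address`, `redirect`, or `sustained_failure`, or null if no reason is set.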

<a id="nestedatt--items--state--disabled--reason--caller"></a>
### Nested Schema for `items.state.disabled.reason.caller`


<a id="nestedatt--items--state--disabled--reason--invalid_address"></a>
### Nested Schema for `items.state.disabled.reason.invalid_address`


<a id="nestedatt--items--state--disabled--reason--redirect"></a>
### Nested Schema for `items.state.disabled.reason.redirect`


<a id="nestedatt--items--state--disabled--reason--sustained_failure"></a>
### Nested Schema for `items.state.disabled.reason.sustained_failure`




<a id="nestedatt--items--state--enabled"></a>
### Nested Schema for `items.state.enabled`



<a id="nestedatt--items--traces"></a>
### Nested Schema for `items.traces`

Read-Only:

- `content_mode` (String) What the exported spans contain.
  Available values: `metadata_only`, `content`.
- `enabled` (Boolean) Whether the destination receives traces. A destination whose `enabled` is false keeps its other settings.
- `endpoint_url` (String) The full URL that the API posts traces to, exactly as registered, or `null` if the destination doesn't have one.

  When it is `null`, the API posts traces to the destination's `endpoint_url` with `/v1/traces` appended.
- `max_content_bytes` (Number) The most bytes of content that one exported span can contain, or `null` if only the API's maximum applies.

  Content means model prompts and responses, and tool inputs and outputs. The API shortens longer content to this size before it delivers the span. A destination whose `content_mode` is `metadata_only` keeps this value, which takes effect once `content_mode` is `content`.
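
The URL fallback and the content settings can be read together, as in this sketch. It assumes that `traces` is never null and that appending the path is a plain string concatenation, which may differ from the API's handling of a trailing slash. The label, output name, and map keys are hypothetical.

```terraform
# "traces" is a hypothetical label.
data "anthropic_beta_telemetry_destinations" "traces" {}

output "trace_export_settings" {
  value = {
    for d in data.anthropic_beta_telemetry_destinations.traces.items :
    d.id => {
      # traces.endpoint_url wins when set; otherwise append the signal path.
      # Assumption: plain concatenation, with no slash normalization.
      url = d.traces.endpoint_url != null ? d.traces.endpoint_url : "${d.endpoint_url}/v1/traces"

      exports_content = d.traces.content_mode == "content"

      # Null means that only the API's maximum applies.
      max_content_bytes = d.traces.max_content_bytes
    }
    # Skip destinations whose traces signal is turned off.
    if d.traces.enabled
  }
}
```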


<a id="nestedatt--items--workspaces"></a>
### Nested Schema for `items.workspaces`

Read-Only:

- `all` (Attributes) (see [below for nested schema](#nestedatt--items--workspaces--all))
- `exclude` (Attributes) (see [below for nested schema](#nestedatt--items--workspaces--exclude))
- `include` (Attributes) (see [below for nested schema](#nestedatt--items--workspaces--include))
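
A sketch that groups destination IDs by how they select workspaces. It assumes that exactly one of `all`, `exclude`, and `include` is non-null on each destination; the schema suggests this but doesn't state it. The label and output name are hypothetical.

```terraform
# "scopes" is a hypothetical label.
data "anthropic_beta_telemetry_destinations" "scopes" {}

output "destination_ids_by_scope" {
  value = {
    for d in data.anthropic_beta_telemetry_destinations.scopes.items :
    # Assumption: exactly one attribute of `workspaces` is non-null.
    # The trailing "..." groups all IDs that share the same key into a list.
    one([for kind, detail in d.workspaces : kind if detail != null]) => d.id...
  }
}
```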

<a id="nestedatt--items--workspaces--all"></a>
### Nested Schema for `items.workspaces.all`


<a id="nestedatt--items--workspaces--exclude"></a>
### Nested Schema for `items.workspaces.exclude`


<a id="nestedatt--items--workspaces--include"></a>
### Nested Schema for `items.workspaces.include`
