---
# generated by https://github.com/hashicorp/terraform-plugin-docs
page_title: "anthropic_beta_tunnel Data Source - Anthropic"
subcategory: ""
description: |-
  Reads an existing MCP tunnel, which lets Anthropic reach MCP servers inside a private network. Requests to MCP server URLs whose host is a subdomain of the tunnel's domain are routed through the tunnel. A tunnel refuses MCP traffic until it has a certificate (anthropic_beta_tunnel_certificate).
  Authenticate with a workload identity federation token that has the scope workspace:manage_tunnels or org:admin. The API refuses API keys and ant auth login logins. A tunnel belongs to the workspace of that token. Tunnels work only for organizations that Anthropic has enabled.
  The tunnel's own token is not exposed as an attribute, so Terraform does not store it. Get it from the Console or the API.
---

# anthropic_beta_tunnel (Data Source)

Reads an existing MCP tunnel, which lets Anthropic reach MCP servers inside a private network. Requests to MCP server URLs whose host is a subdomain of the tunnel's `domain` are routed through the tunnel. A tunnel refuses MCP traffic until it has a certificate (`anthropic_beta_tunnel_certificate`).

Authenticate with a workload identity federation token that has the scope `workspace:manage_tunnels` or `org:admin`. The API refuses API keys and `ant auth login` logins. A tunnel belongs to the workspace of that token. Tunnels work only for organizations that Anthropic has enabled.

The tunnel's own token is not exposed as an attribute, so Terraform does not store it. Get it from the Console or the API.
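
## Example Usage

A minimal sketch of looking up a tunnel by ID and exposing its hostname. It assumes the provider is already configured with a workload identity federation token that has one of the required scopes, and Terraform 1.3 or later for `startswith`. The variable, the `example` label, and the output name are hypothetical.

```terraform
# Hypothetical input: the ID of a tunnel that already exists.
variable "tunnel_id" {
  description = "ID of an existing tunnel (tnl_...)."
  type        = string

  # Catch a mistyped ID before any API call is made.
  validation {
    condition     = startswith(var.tunnel_id, "tnl_")
    error_message = "The tunnel ID must start with \"tnl_\"."
  }
}

# Assumes the provider authenticates with a workload identity federation token.
data "anthropic_beta_tunnel" "example" {
  tunnel_id = var.tunnel_id
}

# Hypothetical output: the Anthropic-assigned hostname of the tunnel.
output "tunnel_domain" {
  value = data.anthropic_beta_tunnel.example.domain
}
```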



<!-- schema generated by tfplugindocs -->
## Schema

### Required

- `tunnel_id` (String) ID of the tunnel (`tnl_...`).

### Optional

- `betas` (List of String) Values to send in the `anthropic-beta` header, in addition to `mcp-tunnels-2026-06-22` (always sent) and the provider's `betas`.
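
A minimal sketch of passing extra header values through `betas`. Both variables and the `with_betas` label are hypothetical, and no specific beta names are assumed; supply the values you need.

```terraform
# Hypothetical input: the ID of an existing tunnel.
variable "tunnel_id" {
  type = string
}

# Hypothetical input: extra anthropic-beta values for this lookup.
variable "extra_betas" {
  type    = list(string)
  default = []
}

data "anthropic_beta_tunnel" "with_betas" {
  tunnel_id = var.tunnel_id

  # Sent in addition to mcp-tunnels-2026-06-22 and the provider's betas.
  betas = var.extra_betas
}
```

Because `mcp-tunnels-2026-06-22` is always sent, it does not need to appear in the list.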

### Read-Only

- `archived_at` (String) RFC 3339 datetime string indicating when the tunnel was archived. Null if it is not archived.
- `created_at` (String) RFC 3339 datetime string indicating when the tunnel was created.
- `display_name` (String) Human-readable name for the tunnel (1-255 characters). Null if unset.
- `domain` (String) Anthropic-assigned hostname for the tunnel. MCP server URLs whose host is a subdomain of this value are routed through the tunnel. Globally unique and never reused, even after the tunnel is archived.
- `id` (String) ID of the tunnel (`tnl_...`).
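
One way to use these attributes is sketched here: fail if the tunnel is archived, build an MCP server URL on a subdomain of `domain`, and fall back to `id` when `display_name` is null. The variables, labels, and output names are hypothetical, and the `https` scheme and `/mcp` path are assumptions about your server. Postconditions need Terraform 1.2 or later.

```terraform
# Hypothetical input: the ID of an existing tunnel.
variable "tunnel_id" {
  type = string
}

# Hypothetical input: the subdomain label chosen for one MCP server.
variable "mcp_subdomain" {
  type = string
}

data "anthropic_beta_tunnel" "active" {
  tunnel_id = var.tunnel_id

  lifecycle {
    # archived_at is null while the tunnel is not archived.
    postcondition {
      condition     = self.archived_at == null
      error_message = "The tunnel is archived."
    }
  }
}

# The host is a subdomain of the tunnel's domain, so it is routed through the tunnel.
# The https scheme and /mcp path are assumptions.
output "mcp_server_url" {
  value = "https://${var.mcp_subdomain}.${data.anthropic_beta_tunnel.active.domain}/mcp"
}

# Use the display name when set, otherwise the tunnel ID.
output "tunnel_label" {
  value = coalesce(
    data.anthropic_beta_tunnel.active.display_name,
    data.anthropic_beta_tunnel.active.id,
  )
}
```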
