---
# generated by https://github.com/hashicorp/terraform-plugin-docs
page_title: "anthropic_beta_tunnel_certificate Data Source - Anthropic"
subcategory: ""
description: |-
  A CA certificate attached to a tunnel. The server certificate of the gateway in your network must chain to it. A tunnel holds at most two non-archived certificates, so that one can replace the other without a gap.
  The API accepts the same credentials and organizations as it does for anthropic_beta_tunnel.
---

# anthropic_beta_tunnel_certificate (Data Source)

A CA certificate attached to a tunnel. The server certificate of the gateway in your network must chain to it. A tunnel holds at most two non-archived certificates, so that one can replace the other without a gap.

The API accepts the same credentials and organizations as it does for `anthropic_beta_tunnel`.
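
## Example Usage

A minimal sketch of looking up one certificate, assuming the provider is already configured elsewhere in the module with credentials the API accepts. The variable names, the `example` label, and the output name are hypothetical; only the data source name and its attributes come from this page.

```terraform
# Assumption: the provider is configured elsewhere in this module.

# Hypothetical input: the tunnel that holds the certificate.
variable "tunnel_id" {
  type        = string
  description = "ID of the tunnel (tnl_...)."
}

# Hypothetical input: the certificate to read.
variable "certificate_id" {
  type        = string
  description = "ID of the certificate (tcrt_...)."
}

# Both arguments are required.
data "anthropic_beta_tunnel_certificate" "example" {
  tunnel_id      = var.tunnel_id
  certificate_id = var.certificate_id
}

# Hypothetical output: expose the SHA-256 fingerprint to the caller.
output "certificate_fingerprint" {
  value = data.anthropic_beta_tunnel_certificate.example.fingerprint
}
```

The data source reads a single certificate, so inspecting both certificates of a tunnel during a replacement with this data source takes two `data` blocks (or one block with `for_each`). The `anthropic_beta_tunnel_certificates` data source returns certificates as a list in `items`.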



<!-- schema generated by tfplugindocs -->
## Schema

### Required

- `certificate_id` (String) ID of the certificate (`tcrt_...`).
- `tunnel_id` (String) ID of the tunnel (`tnl_...`).

### Optional

- `betas` (List of String) Values to send in the `anthropic-beta` header, in addition to `mcp-tunnels-2026-06-22` (always sent) and the provider's `betas`.
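
A sketch of passing extra header values for this data source only, assuming the provider is configured elsewhere. The variables and the `with_betas` label are hypothetical, and no real beta value is named here; supply the values that apply to your organization.

```terraform
# Hypothetical inputs identifying the certificate.
variable "tunnel_id" {
  type = string
}

variable "certificate_id" {
  type = string
}

# Hypothetical input: extra values for the anthropic-beta header.
variable "extra_betas" {
  type    = list(string)
  default = []
}

data "anthropic_beta_tunnel_certificate" "with_betas" {
  tunnel_id      = var.tunnel_id
  certificate_id = var.certificate_id

  # Sent in addition to mcp-tunnels-2026-06-22 and the provider's betas.
  betas = var.extra_betas
}
```

Because `mcp-tunnels-2026-06-22` is always sent, it does not need to appear in the list.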

### Read-Only

- `archived_at` (String) RFC 3339 datetime string indicating when the certificate was archived, or `null` if it is still in the trusted set.
- `created_at` (String) RFC 3339 datetime string indicating when the certificate was registered.
- `expires_at` (String) RFC 3339 datetime string indicating when the certificate expires, or `null` if it does not expire.
- `fingerprint` (String) Lowercase hex SHA-256 fingerprint of the certificate's DER encoding.
- `id` (String) ID of the certificate (`tcrt_...`).
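
One possible use of the read-only attributes is to stop a run when the certificate is archived, does not match a local copy, or is close to expiry. This is a sketch, assuming Terraform 1.5 or later (for `plantimestamp`), a provider configured elsewhere, and a local DER-encoded copy of the CA certificate. The variables, the `checked` label, and the 30-day margin are hypothetical.

```terraform
# Hypothetical inputs identifying the certificate.
variable "tunnel_id" {
  type = string
}

variable "certificate_id" {
  type = string
}

# Hypothetical input: path to a local DER-encoded (not PEM) copy of the CA certificate.
variable "ca_der_path" {
  type = string
}

data "anthropic_beta_tunnel_certificate" "checked" {
  tunnel_id      = var.tunnel_id
  certificate_id = var.certificate_id

  lifecycle {
    # archived_at is null while the certificate is in the trusted set.
    postcondition {
      condition     = self.archived_at == null
      error_message = "The certificate has been archived."
    }

    # filesha256 hashes the raw file bytes and returns lowercase hex.
    postcondition {
      condition     = self.fingerprint == filesha256(var.ca_der_path)
      error_message = "The fingerprint does not match the local CA certificate."
    }

    # Assumption: a 30-day (720h) margin. A null expires_at means no expiry.
    postcondition {
      condition = (
        self.expires_at == null
        ? true
        : timecmp(self.expires_at, timeadd(plantimestamp(), "720h")) > 0
      )
      error_message = "The certificate expires within 30 days."
    }
  }
}
```

The fingerprint covers the DER encoding, so hashing a PEM file yields a different value. A PEM certificate can be converted first with `openssl x509 -in ca.pem -outform DER -out ca.der` (file names hypothetical).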
