---
# generated by https://github.com/hashicorp/terraform-plugin-docs
page_title: "anthropic_beta_tunnel_certificates Data Source - Anthropic"
subcategory: ""
description: |-
  
---

# anthropic_beta_tunnel_certificates (Data Source)

Lists the certificates registered against a tunnel.

<!-- schema generated by tfplugindocs -->
## Schema

### Required

- `tunnel_id` (String) ID of the tunnel (`tnl_...`).

### Optional

- `betas` (List of String) Values to send in the `anthropic-beta` header, in addition to `mcp-tunnels-2026-06-22` (always sent) and the provider's `betas`.
- `include_archived` (Boolean) Whether to include archived certificates in the results. Defaults to `false`.
- `max_items` (Number) Maximum number of items to fetch. If unset or `0`, all items are fetched.
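
The required and optional arguments above can be combined as in this minimal sketch. It assumes the Anthropic provider is already configured. The variable name `tunnel_id`, the block label `example`, and the limit of `50` are hypothetical choices made for illustration.

```terraform
# Hypothetical input variable: supplies the tunnel ID (tnl_...).
variable "tunnel_id" {
  type        = string
  description = "ID of the tunnel whose certificates are listed."
}

# Assumes the provider is configured elsewhere; the label "example" is hypothetical.
data "anthropic_beta_tunnel_certificates" "example" {
  tunnel_id = var.tunnel_id

  # Also return archived certificates (the default is false).
  include_archived = true

  # Illustrative cap; omit it or set it to 0 to fetch all items.
  max_items = 50
}
```

The sketch leaves `betas` unset because `mcp-tunnels-2026-06-22` and the provider's `betas` are already sent.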

### Read-Only

- `items` (Attributes List) The certificates returned by the data source (see [below for nested schema](#nestedatt--items)).

<a id="nestedatt--items"></a>
### Nested Schema for `items`

Read-Only:

- `archived_at` (String) RFC 3339 datetime string indicating when the certificate was archived, or `null` if it is still in the trusted set.
- `created_at` (String) RFC 3339 datetime string indicating when the certificate was registered.
- `expires_at` (String) RFC 3339 datetime string indicating when the certificate expires, or `null` if it does not expire.
- `fingerprint` (String) Lowercase hex SHA-256 fingerprint of the certificate's DER encoding.
- `id` (String) Unique identifier for the certificate, prefixed with `tcrt_`.
- `tunnel_id` (String) ID of the tunnel the certificate is registered against.
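
One possible use of these attributes is to separate trusted certificates from archived ones and flag those nearing expiry. This is a sketch that assumes a configured provider and Terraform 1.5 or later (for `plantimestamp`). The variable, label, local, and output names, as well as the 30-day window, are hypothetical.

```terraform
# Hypothetical input variable: supplies the tunnel ID (tnl_...).
variable "audit_tunnel_id" {
  type = string
}

# Assumes the provider is configured elsewhere; the label "audit" is hypothetical.
data "anthropic_beta_tunnel_certificates" "audit" {
  tunnel_id        = var.audit_tunnel_id
  include_archived = true
}

locals {
  # A null archived_at means the certificate is still in the trusted set.
  trusted = [
    for cert in data.anthropic_beta_tunnel_certificates.audit.items : cert
    if cert.archived_at == null
  ]

  # Drop non-expiring certificates so that timecmp never receives null.
  trusted_with_expiry = [
    for cert in local.trusted : cert
    if cert.expires_at != null
  ]

  # Assumed warning window: 720 hours (30 days) from the time of the plan.
  expiry_cutoff = timeadd(plantimestamp(), "720h")
}

# Map of certificate ID (tcrt_ prefix) to SHA-256 fingerprint, trusted certificates only.
output "trusted_fingerprints" {
  value = { for cert in local.trusted : cert.id => cert.fingerprint }
}

# IDs of trusted certificates that expire at or before the cutoff,
# including any whose expiry has already passed.
output "expiring_certificate_ids" {
  value = [
    for cert in local.trusted_with_expiry : cert.id
    if timecmp(cert.expires_at, local.expiry_cutoff) <= 0
  ]
}
```

Using `timecmp` rather than comparing the raw strings keeps the check correct when timestamps carry different UTC offsets.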
