---
# generated by https://github.com/hashicorp/terraform-plugin-docs
page_title: "anthropic_beta_tunnels Data Source - Anthropic"
subcategory: ""
description: |-
  Lists tunnels, optionally including archived ones.
---

# anthropic_beta_tunnels (Data Source)

Lists tunnels, optionally including archived ones.

<!-- schema generated by tfplugindocs -->
## Schema

### Optional

- `betas` (List of String) Extra values to send in the `anthropic-beta` header. They are sent in addition to `mcp-tunnels-2026-06-22` (always sent) and the provider's own `betas`.
- `include_archived` (Boolean) Whether to include archived tunnels in the results. Defaults to `false`.
- `max_items` (Number) Maximum number of tunnels to fetch. If unset or `0`, all tunnels are fetched.
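
A minimal sketch of the optional arguments used together, assuming the Anthropic provider is already installed and configured elsewhere in the module. The names `extra_betas`, `capped`, and `tunnel_count`, and the limit of `50`, are hypothetical choices for illustration.

```terraform
# Hypothetical variable: extra beta values for this data source only.
variable "extra_betas" {
  type    = list(string)
  default = []
}

# Assumes the provider is configured elsewhere; "capped" is a hypothetical label.
data "anthropic_beta_tunnels" "capped" {
  # Sent alongside mcp-tunnels-2026-06-22 and the provider's betas.
  betas = var.extra_betas

  # Archived tunnels are excluded unless this is true.
  include_archived = true

  # Illustrative limit; omit it or set it to 0 to fetch all tunnels.
  max_items = 50
}

# Hypothetical output: how many tunnels were returned.
output "tunnel_count" {
  value = length(data.anthropic_beta_tunnels.capped.items)
}
```

`mcp-tunnels-2026-06-22` does not need to be listed in `betas`, since it is always sent.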

### Read-Only

- `items` (Attributes List) The tunnels returned by the data source (see [below for nested schema](#nestedatt--items)).

<a id="nestedatt--items"></a>
### Nested Schema for `items`

Read-Only:

- `archived_at` (String) RFC 3339 timestamp of when the tunnel was archived. `null` if the tunnel is not archived.
- `created_at` (String) RFC 3339 timestamp of when the tunnel was created.
- `display_name` (String) Human-readable name for the tunnel (1 to 255 characters). `null` if unset.
- `domain` (String) Anthropic-assigned hostname for the tunnel. MCP server URLs whose host is a subdomain of this value are routed through the tunnel. Globally unique and never reused, even after the tunnel is archived.
- `id` (String) Unique identifier for the tunnel, prefixed with `tnl_`.
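
One way to use these attributes is sketched below: it separates active tunnels from archived ones, handles a `null` `display_name`, and applies the `domain` rule to a given MCP server URL. It assumes a configured provider and Terraform 1.3 or later (for `endswith`). The variable, local, and output names are hypothetical, and the suffix check is a local approximation of the subdomain rule rather than the service's actual routing logic.

```terraform
# Hypothetical input: a URL of the form scheme://host[:port][/path].
variable "mcp_server_url" {
  type = string
}

# Assumes the provider is configured elsewhere; "all" is a hypothetical label.
data "anthropic_beta_tunnels" "all" {
  include_archived = true
}

locals {
  # archived_at is null for tunnels that are not archived.
  active_tunnels = [
    for t in data.anthropic_beta_tunnels.all.items : t
    if t.archived_at == null
  ]

  # Capture the host part of the URL (assumes no user:password@ prefix).
  mcp_host = lower(regex("^[A-Za-z][A-Za-z0-9+.-]*://([^/:?#]+)", var.mcp_server_url)[0])
}

# Map each active tunnel ID to a label, falling back to the ID when unnamed.
output "active_tunnel_labels" {
  value = { for t in local.active_tunnels : t.id => coalesce(t.display_name, t.id) }
}

# IDs of active tunnels whose domain is a parent of the URL's host.
output "matching_tunnel_ids" {
  value = [
    for t in local.active_tunnels : t.id
    if endswith(local.mcp_host, ".${lower(t.domain)}")
  ]
}
```

The leading dot in the suffix restricts matches to subdomains, so a host that merely ends in the same characters as `domain` is not counted.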
