---
# generated by https://github.com/hashicorp/terraform-plugin-docs
page_title: "anthropic_beta_vault Data Source - Anthropic"
subcategory: ""
description: |-
  A vault that stores credentials for use by agents during sessions.
---

# anthropic_beta_vault (Data Source)

A vault that stores credentials for use by agents during sessions.



<!-- schema generated by tfplugindocs -->
## Schema

### Required

- `vault_id` (String) Unique identifier of the vault to retrieve.
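
A minimal sketch of a lookup, assuming the Anthropic provider is already configured and the vault already exists. The `vault_id` variable and the `example` label are hypothetical names chosen for illustration.

```terraform
# Hypothetical input variable holding the ID of an existing vault.
variable "vault_id" {
  type        = string
  description = "Unique identifier of the vault to retrieve."
}

# Assumes the Anthropic provider is configured elsewhere in this module.
# "example" is a hypothetical label; vault_id is the only required argument.
data "anthropic_beta_vault" "example" {
  vault_id = var.vault_id
}
```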

### Optional

- `betas` (List of String) Values to send in the `anthropic-beta` header, in addition to `managed-agents-2026-04-01` (always sent) and the provider's `betas`.
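
One way to pass extra header values is sketched here, assuming the provider is already configured. The `vault_id` and `extra_betas` variables and the `with_betas` label are hypothetical, and no specific beta names are assumed.

```terraform
# Hypothetical input variable holding the ID of an existing vault.
variable "vault_id" {
  type = string
}

# Hypothetical list of additional anthropic-beta header values; empty by default.
variable "extra_betas" {
  type    = list(string)
  default = []
}

# Assumes the Anthropic provider is configured elsewhere in this module.
data "anthropic_beta_vault" "with_betas" {
  vault_id = var.vault_id

  # Sent in addition to managed-agents-2026-04-01 and the provider's betas.
  betas = var.extra_betas
}
```

Because `managed-agents-2026-04-01` is always sent, it does not need to appear in this list.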

### Read-Only

- `archived_at` (String) When the vault was archived. Null if not archived.
- `created_at` (String) When the vault was created, as an RFC 3339 timestamp.
- `display_name` (String) Human-readable name for the vault.
- `id` (String) Unique identifier of the vault.
- `metadata` (Map of String) Arbitrary key-value metadata attached to the vault.
- `updated_at` (String) When the vault was last updated, as an RFC 3339 timestamp.
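
The read-only attributes can be consumed roughly as follows. This sketch assumes Terraform 1.2 or later (for `postcondition`) and a configured provider. The `vault_id` variable, the `active` label, the output names, and the `team` metadata key are all hypothetical.

```terraform
# Hypothetical input variable holding the ID of an existing vault.
variable "vault_id" {
  type = string
}

# Assumes Terraform 1.2+ and an Anthropic provider configured elsewhere.
data "anthropic_beta_vault" "active" {
  vault_id = var.vault_id

  lifecycle {
    # archived_at is null unless the vault has been archived.
    postcondition {
      condition     = self.archived_at == null
      error_message = "The requested vault has been archived."
    }
  }
}

# Expose the human-readable name.
output "vault_name" {
  value = data.anthropic_beta_vault.active.display_name
}

# formatdate accepts RFC 3339 input; keep only the calendar date.
output "vault_created_on" {
  value = formatdate("YYYY-MM-DD", data.anthropic_beta_vault.active.created_at)
}

# "team" is a hypothetical metadata key; fall back if it is absent.
output "vault_team" {
  value = try(data.anthropic_beta_vault.active.metadata["team"], "unassigned")
}
```

`try` is used for the metadata lookup because the keys are arbitrary, so a given key may not be present.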
