---
# generated by https://github.com/hashicorp/terraform-plugin-docs
page_title: "anthropic_beta_vault_credential Data Source - Anthropic"
subcategory: ""
description: |-
  A credential stored in a vault. Sensitive fields are never returned in responses.
---

# anthropic_beta_vault_credential (Data Source)

A credential stored in a vault. Sensitive fields are never returned in responses.
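
## Example Usage

A minimal lookup might look like the sketch below. It assumes the provider is already configured; the variable names, the `example` label, and the output name are hypothetical.

```terraform
# Hypothetical input variables holding the two required identifiers.
variable "vault_id" {
  type = string
}

variable "credential_id" {
  type = string
}

# Assumes the Anthropic provider is configured elsewhere.
data "anthropic_beta_vault_credential" "example" {
  vault_id      = var.vault_id
  credential_id = var.credential_id
}

# Expose a non-sensitive, read-only attribute.
output "credential_display_name" {
  value = data.anthropic_beta_vault_credential.example.display_name
}
```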



<!-- schema generated by tfplugindocs -->
## Schema

### Required

- `credential_id` (String) Unique identifier of the credential to retrieve.
- `vault_id` (String) Identifier of the vault containing the credential.

### Optional

- `betas` (List of String) Values to send in the `anthropic-beta` header, in addition to `managed-agents-2026-04-01` (always sent) and the provider's `betas`.
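
A sketch of passing an extra header value, assuming the provider is already configured. The identifiers and the beta name are hypothetical placeholders.

```terraform
data "anthropic_beta_vault_credential" "with_betas" {
  vault_id      = "example-vault-id"      # hypothetical placeholder
  credential_id = "example-credential-id" # hypothetical placeholder

  # Hypothetical beta name, sent alongside managed-agents-2026-04-01
  # and the provider's betas.
  betas = ["example-beta-name"]
}
```

Because `managed-agents-2026-04-01` is always sent, it does not need to appear in this list.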

### Read-Only

- `archived_at` (String) When the credential was archived. Null if not archived.
- `auth` (Attributes) Authentication configuration for this credential. (see [below for nested schema](#nestedatt--auth))
- `created_at` (String) When the credential was created, in RFC 3339 format.
- `display_name` (String) Human-readable name for the credential.
- `id` (String) Unique identifier of the credential.
- `metadata` (Map of String) Arbitrary key-value metadata attached to the credential.
- `updated_at` (String) When the credential was last updated, in RFC 3339 format.
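
Since `archived_at` is null for credentials that are not archived, one way to reject an archived credential is a `postcondition`. This sketch assumes Terraform 1.2 or later and a configured provider; the identifiers are hypothetical placeholders.

```terraform
data "anthropic_beta_vault_credential" "active" {
  vault_id      = "example-vault-id"      # hypothetical placeholder
  credential_id = "example-credential-id" # hypothetical placeholder

  lifecycle {
    # Assumes Terraform 1.2+. Raises an error if the credential is archived.
    postcondition {
      condition     = self.archived_at == null
      error_message = "The credential has been archived."
    }
  }
}
```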

<a id="nestedatt--auth"></a>
### Nested Schema for `auth`

Read-Only:

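- `environment_variable` (Attributes) Configuration for an environment variable credential. (see [below for nested schema](#nestedatt--auth--environment_variable))
- `mcp_oauth` (Attributes) Configuration for an MCP server credential that uses OAuth. (see [below for nested schema](#nestedatt--auth--mcp_oauth))
- `static_bearer` (Attributes) Configuration for an MCP server credential that uses a static bearer token. (see [below for nested schema](#nestedatt--auth--static_bearer))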
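
A rough way to detect which kind of credential was returned, assuming only one of these three attributes is non-null for a given credential. The identifiers, local name, and output name are hypothetical.

```terraform
data "anthropic_beta_vault_credential" "example" {
  vault_id      = "example-vault-id"      # hypothetical placeholder
  credential_id = "example-credential-id" # hypothetical placeholder
}

locals {
  # Assumption: at most one attribute of auth is non-null.
  # one() returns that attribute's name, and errors if there are several.
  auth_type = one([
    for name, block in data.anthropic_beta_vault_credential.example.auth :
    name if block != null
  ])
}

output "auth_type" {
  value = local.auth_type
  # The comparison can touch objects holding sensitive URLs,
  # so the result may inherit their sensitivity.
  sensitive = true
}
```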

<a id="nestedatt--auth--environment_variable"></a>
### Nested Schema for `auth.environment_variable`

Read-Only:

- `injection_location` (Attributes) Where in the outbound request the secret value is substituted. (see [below for nested schema](#nestedatt--auth--environment_variable--injection_location))
- `networking` (Attributes) Outbound hosts for which the secret value is substituted. (see [below for nested schema](#nestedatt--auth--environment_variable--networking))
- `secret_name` (String) Name of the environment variable.

<a id="nestedatt--auth--environment_variable--injection_location"></a>
### Nested Schema for `auth.environment_variable.injection_location`

Read-Only:

- `body` (Boolean) Whether the placeholder is replaced with the secret value in the request body.
- `header` (Boolean) Whether the placeholder is replaced with the secret value in request header values.
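
These two flags can be collected into a single list, as in the sketch below. The identifiers, local names, and output name are hypothetical.

```terraform
data "anthropic_beta_vault_credential" "example" {
  vault_id      = "example-vault-id"      # hypothetical placeholder
  credential_id = "example-credential-id" # hypothetical placeholder
}

locals {
  env = data.anthropic_beta_vault_credential.example.auth.environment_variable

  # try() falls back to null when env is null; compact() drops empty strings.
  injection_targets = compact([
    try(local.env.injection_location.header, null) == true ? "header" : "",
    try(local.env.injection_location.body, null) == true ? "body" : "",
  ])
}

output "injection_targets" {
  value = local.injection_targets
}
```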


<a id="nestedatt--auth--environment_variable--networking"></a>
### Nested Schema for `auth.environment_variable.networking`

Read-Only:

- `limited` (Attributes) (see [below for nested schema](#nestedatt--auth--environment_variable--networking--limited))
- `unrestricted` (Attributes) (see [below for nested schema](#nestedatt--auth--environment_variable--networking--unrestricted))

<a id="nestedatt--auth--environment_variable--networking--limited"></a>
### Nested Schema for `auth.environment_variable.networking.limited`

Read-Only:

- `allowed_hosts` (List of String) Destination hosts of the outbound requests into which the credential's secret is substituted.

An entry without a wildcard matches the request host exactly. A wildcard entry such as `*.example.com` matches any subdomain of `example.com` but not `example.com` itself.
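
The matching rule can be approximated locally, which may help when checking a host against `allowed_hosts`. This sketch needs Terraform 1.3 or later, uses hypothetical host names, and is not the service's own matcher.

```terraform
locals {
  # Hypothetical values; allowed_hosts could come from the data source instead.
  allowed_hosts = ["api.internal.test", "*.example.com"]
  candidates    = ["api.internal.test", "v1.example.com", "example.com"]

  # startswith/endswith need Terraform 1.3+.
  # "*.example.com" becomes the suffix ".example.com", which the bare domain lacks.
  host_allowed = {
    for host in local.candidates : host => anytrue([
      for entry in local.allowed_hosts :
      startswith(entry, "*.") ? endswith(host, trimprefix(entry, "*")) : host == entry
    ])
  }
}

# api.internal.test => true, v1.example.com => true, example.com => false
output "host_allowed" {
  value = local.host_allowed
}
```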


<a id="nestedatt--auth--environment_variable--networking--unrestricted"></a>
### Nested Schema for `auth.environment_variable.networking.unrestricted`




<a id="nestedatt--auth--mcp_oauth"></a>
### Nested Schema for `auth.mcp_oauth`

Read-Only:

- `expires_at` (String) When the credential's access token expires, in RFC 3339 format. Absent if the expiry isn't known.
- `mcp_server_url` (String, Sensitive) URL of the MCP server this credential authenticates against.
- `refresh` (Attributes) Refresh token configuration, if the credential supports token refresh. (see [below for nested schema](#nestedatt--auth--mcp_oauth--refresh))
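
One possible use of `expires_at` is a warning when the access token has already expired. This sketch needs Terraform 1.5 or later; the identifiers, local name, and check name are hypothetical.

```terraform
data "anthropic_beta_vault_credential" "example" {
  vault_id      = "example-vault-id"      # hypothetical placeholder
  credential_id = "example-credential-id" # hypothetical placeholder
}

locals {
  # expires_at is absent if the expiry isn't known; try() falls back to null if it can't be read.
  expires_at = try(data.anthropic_beta_vault_credential.example.auth.mcp_oauth.expires_at, null)
}

# Check blocks and plantimestamp() need Terraform 1.5+.
check "access_token_not_expired" {
  assert {
    # timecmp() returns 1 when expires_at is later than the plan time.
    condition     = local.expires_at == null ? true : timecmp(local.expires_at, plantimestamp()) > 0
    error_message = "The credential's access token has expired."
  }
}
```

A failed `check` assertion produces a warning rather than an error, so the plan still proceeds.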

<a id="nestedatt--auth--mcp_oauth--refresh"></a>
### Nested Schema for `auth.mcp_oauth.refresh`

Read-Only:

- `client_id` (String) The OAuth client ID used when refreshing the access token.
- `resource` (String) OAuth resource indicator.
- `scope` (String) OAuth scope for the refresh request.
- `token_endpoint` (String, Sensitive) Token endpoint URL used to refresh the access token.
- `token_endpoint_auth` (Attributes) How the client authenticates to the token endpoint. (see [below for nested schema](#nestedatt--auth--mcp_oauth--refresh--token_endpoint_auth))

<a id="nestedatt--auth--mcp_oauth--refresh--token_endpoint_auth"></a>
### Nested Schema for `auth.mcp_oauth.refresh.token_endpoint_auth`

Read-Only:

- `client_secret_basic` (Attributes) (see [below for nested schema](#nestedatt--auth--mcp_oauth--refresh--token_endpoint_auth--client_secret_basic))
- `client_secret_post` (Attributes) (see [below for nested schema](#nestedatt--auth--mcp_oauth--refresh--token_endpoint_auth--client_secret_post))
- `none` (Attributes) (see [below for nested schema](#nestedatt--auth--mcp_oauth--refresh--token_endpoint_auth--none))

<a id="nestedatt--auth--mcp_oauth--refresh--token_endpoint_auth--client_secret_basic"></a>
### Nested Schema for `auth.mcp_oauth.refresh.token_endpoint_auth.client_secret_basic`


<a id="nestedatt--auth--mcp_oauth--refresh--token_endpoint_auth--client_secret_post"></a>
### Nested Schema for `auth.mcp_oauth.refresh.token_endpoint_auth.client_secret_post`


<a id="nestedatt--auth--mcp_oauth--refresh--token_endpoint_auth--none"></a>
### Nested Schema for `auth.mcp_oauth.refresh.token_endpoint_auth.none`





<a id="nestedatt--auth--static_bearer"></a>
### Nested Schema for `auth.static_bearer`

Read-Only:

- `mcp_server_url` (String, Sensitive) URL of the MCP server this credential authenticates against.
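
Because `mcp_server_url` is marked sensitive, a root module output that exposes it must also be marked sensitive. The identifiers and output name are hypothetical.

```terraform
data "anthropic_beta_vault_credential" "example" {
  vault_id      = "example-vault-id"      # hypothetical placeholder
  credential_id = "example-credential-id" # hypothetical placeholder
}

output "mcp_server_url" {
  value = try(
    data.anthropic_beta_vault_credential.example.auth.static_bearer.mcp_server_url,
    null,
  )
  # Required because the value derives from a sensitive attribute.
  sensitive = true
}
```

Marking the output sensitive hides it in plan and apply output, but the value is still stored in the state file.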
