---
# generated by https://github.com/hashicorp/terraform-plugin-docs
page_title: "anthropic_beta_vault_credentials Data Source - Anthropic"
subcategory: ""
description: |-
  Lists the credentials stored in a vault.
---

# anthropic_beta_vault_credentials (Data Source)

Lists the credentials stored in a vault.

<!-- schema generated by tfplugindocs -->
## Schema

### Required

- `vault_id` (String) Identifier of the vault to list credentials for.

### Optional

- `betas` (List of String) Values to send in the `anthropic-beta` header, in addition to `managed-agents-2026-04-01` (always sent) and the provider's `betas`.
- `include_archived` (Boolean) Whether to include archived credentials in the results. Defaults to `false`.
- `max_items` (Number) Maximum number of items to fetch. If unset or 0, all items are fetched.
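
A minimal sketch of how these arguments fit together, assuming the Anthropic provider is already configured. The variable `vault_id`, the label `example`, the output name, and the limit of 50 are hypothetical choices for illustration.

```terraform
# Hypothetical input: the vault whose credentials should be listed.
variable "vault_id" {
  type = string
}

data "anthropic_beta_vault_credentials" "example" {
  vault_id = var.vault_id

  # Archived credentials are left out unless this is set to true.
  include_archived = true

  # Illustrative cap; omit it or set it to 0 to fetch every item.
  max_items = 50
}

# IDs of the credentials that were fetched.
output "credential_ids" {
  value = [for c in data.anthropic_beta_vault_credentials.example.items : c.id]
}
```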

### Read-Only

- `items` (Attributes List) The credentials returned by the data source. (see [below for nested schema](#nestedatt--items))

<a id="nestedatt--items"></a>
### Nested Schema for `items`

Read-Only:

- `archived_at` (String) When the credential was archived. Null if not archived.
- `auth` (Attributes) Authentication configuration for this credential. (see [below for nested schema](#nestedatt--items--auth))
- `created_at` (String) When the credential was created, in RFC 3339 format.
- `display_name` (String) Human-readable name for the credential.
- `id` (String) The unique ID of the credential (`vcrd_...`).
- `metadata` (Map of String) Arbitrary key-value metadata attached to the credential.
- `updated_at` (String) When the credential was last updated, in RFC 3339 format.
- `vault_id` (String) Identifier of the vault this credential belongs to.
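
Because `archived_at` is null for credentials that are not archived, it can be used to split the results. The sketch below is one way to do that; the variable `vault_id`, the label `all`, and the output names are hypothetical.

```terraform
# Hypothetical input: the vault to inspect.
variable "vault_id" {
  type = string
}

data "anthropic_beta_vault_credentials" "all" {
  vault_id         = var.vault_id
  include_archived = true
}

# Credential ID => display name, for credentials that are not archived.
output "active_credentials" {
  value = {
    for c in data.anthropic_beta_vault_credentials.all.items :
    c.id => c.display_name if c.archived_at == null
  }
}

# Credential ID => archive time, for archived credentials.
output "archived_credentials" {
  value = {
    for c in data.anthropic_beta_vault_credentials.all.items :
    c.id => c.archived_at if c.archived_at != null
  }
}
```

Both maps are keyed by `id` because it is unique, whereas nothing in the schema says `display_name` is.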

<a id="nestedatt--items--auth"></a>
### Nested Schema for `items.auth`

Read-Only:

- `environment_variable` (Attributes) (see [below for nested schema](#nestedatt--items--auth--environment_variable))
- `mcp_oauth` (Attributes) (see [below for nested schema](#nestedatt--items--auth--mcp_oauth))
- `static_bearer` (Attributes) (see [below for nested schema](#nestedatt--items--auth--static_bearer))
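
A sketch for finding out which kind of authentication each credential uses. The variable `vault_id`, the label `example`, and the output name are hypothetical.

```terraform
# Hypothetical input: the vault to inspect.
variable "vault_id" {
  type = string
}

data "anthropic_beta_vault_credentials" "example" {
  vault_id = var.vault_id
}

# Credential ID => names of the populated `auth` attributes.
output "credential_auth_types" {
  value = {
    for c in data.anthropic_beta_vault_credentials.example.items :
    c.id => [for kind, config in c.auth : kind if config != null]
    if c.auth != null
  }

  # Some `auth` objects hold sensitive attributes, and Terraform may carry
  # that sensitivity over to values derived from them.
  sensitive = true
}
```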

<a id="nestedatt--items--auth--environment_variable"></a>
### Nested Schema for `items.auth.environment_variable`

Read-Only:

- `injection_location` (Attributes) Where in the outbound request the secret value is substituted. (see [below for nested schema](#nestedatt--items--auth--environment_variable--injection_location))
- `networking` (Attributes) Outbound hosts for which the secret value is substituted. (see [below for nested schema](#nestedatt--items--auth--environment_variable--networking))
- `secret_name` (String) Name of the environment variable.

<a id="nestedatt--items--auth--environment_variable--injection_location"></a>
### Nested Schema for `items.auth.environment_variable.injection_location`

Read-Only:

- `body` (Boolean) Whether the placeholder is substituted in the request body.
- `header` (Boolean) Whether the placeholder is substituted in request header values.
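
A sketch that reports where each environment variable credential is substituted, assuming `environment_variable` is null for other kinds of credential. The variable `vault_id`, the label `example`, and the output name are hypothetical.

```terraform
# Hypothetical input: the vault to inspect.
variable "vault_id" {
  type = string
}

data "anthropic_beta_vault_credentials" "example" {
  vault_id = var.vault_id
}

# Credential ID => variable name and substitution locations.
output "secret_injection" {
  value = {
    for c in data.anthropic_beta_vault_credentials.example.items :
    c.id => {
      secret_name = c.auth.environment_variable.secret_name
      # try() yields null if `injection_location` itself is null.
      in_header = try(c.auth.environment_variable.injection_location.header, null)
      in_body   = try(c.auth.environment_variable.injection_location.body, null)
    }
    # Assumption: this attribute is null for other credential kinds.
    if try(c.auth.environment_variable, null) != null
  }
}
```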


<a id="nestedatt--items--auth--environment_variable--networking"></a>
### Nested Schema for `items.auth.environment_variable.networking`

Read-Only:

- `limited` (Attributes) (see [below for nested schema](#nestedatt--items--auth--environment_variable--networking--limited))
- `unrestricted` (Attributes) (see [below for nested schema](#nestedatt--items--auth--environment_variable--networking--unrestricted))
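
A sketch that separates the two networking modes, assuming the mode in use is the non-null attribute (`unrestricted` has no fields of its own, so only its presence can be tested). The variable `vault_id`, the label `example`, and the output names are hypothetical.

```terraform
# Hypothetical input: the vault to inspect.
variable "vault_id" {
  type = string
}

data "anthropic_beta_vault_credentials" "example" {
  vault_id = var.vault_id
}

# IDs of credentials that use unrestricted networking.
output "unrestricted_credential_ids" {
  value = [
    for c in data.anthropic_beta_vault_credentials.example.items : c.id
    # Assumption: `unrestricted` is non-null only when that mode is in use.
    if try(c.auth.environment_variable.networking.unrestricted, null) != null
  ]
}

# Credential ID => allowed hosts, for credentials with limited networking.
output "allowed_hosts" {
  value = {
    for c in data.anthropic_beta_vault_credentials.example.items :
    c.id => c.auth.environment_variable.networking.limited.allowed_hosts
    if try(c.auth.environment_variable.networking.limited, null) != null
  }
}
```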

<a id="nestedatt--items--auth--environment_variable--networking--limited"></a>
### Nested Schema for `items.auth.environment_variable.networking.limited`

Read-Only:

- `allowed_hosts` (List of String) Destination hosts of the outbound requests into which the credential's secret is substituted.

  An entry without a wildcard must match the request host exactly. A wildcard entry such as `*.example.com` matches any subdomain of `example.com` but not `example.com` itself.
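
The matching rule can be approximated locally to see which hosts a list would cover. This is a sketch rather than the service's own matcher: the host lists and names are hypothetical, and `startswith` and `endswith` require Terraform 1.3 or later.

```terraform
locals {
  # Hypothetical values standing in for `allowed_hosts` and request hosts.
  allowed_hosts = ["api.example.org", "*.example.com"]
  request_hosts = ["api.example.org", "api.example.com", "example.com"]
}

# Request host => whether any entry matches it.
output "host_matches" {
  value = {
    for host in local.request_hosts :
    host => anytrue([
      for entry in local.allowed_hosts :
      # "*.example.com" becomes the suffix ".example.com". The leading dot is
      # what excludes the bare domain.
      (startswith(entry, "*.") ? endswith(host, trimprefix(entry, "*")) : host == entry)
    ])
  }
}
```

With these values, `api.example.org` and `api.example.com` map to `true`, and `example.com` maps to `false`.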


<a id="nestedatt--items--auth--environment_variable--networking--unrestricted"></a>
### Nested Schema for `items.auth.environment_variable.networking.unrestricted`




<a id="nestedatt--items--auth--mcp_oauth"></a>
### Nested Schema for `items.auth.mcp_oauth`

Read-Only:

- `expires_at` (String) When the credential's access token expires, in RFC 3339 format. Absent if the expiry isn't known.
- `mcp_server_url` (String, Sensitive) URL of the MCP server this credential authenticates against.
- `refresh` (Attributes) Refresh token configuration, if the credential supports token refresh. (see [below for nested schema](#nestedatt--items--auth--mcp_oauth--refresh))
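
Since `expires_at` is an RFC 3339 timestamp, it can be compared with Terraform's time functions. A minimal sketch, assuming an unknown expiry appears as null; the 24-hour window, the variable `vault_id`, the label `example`, and the output name are hypothetical, and `plantimestamp` requires Terraform 1.5 or later.

```terraform
# Hypothetical input: the vault to inspect.
variable "vault_id" {
  type = string
}

data "anthropic_beta_vault_credentials" "example" {
  vault_id = var.vault_id
}

locals {
  # Illustrative cutoff: 24 hours after the time of the plan.
  expiry_cutoff = timeadd(plantimestamp(), "24h")
}

# IDs of OAuth credentials whose token expires before the cutoff,
# including tokens that have already expired.
output "expiring_credential_ids" {
  value = [
    for c in data.anthropic_beta_vault_credentials.example.items : c.id
    # Assumption: an unknown expiry is null. try() then falls back to false,
    # as it does for credentials that are not OAuth credentials.
    if try(timecmp(c.auth.mcp_oauth.expires_at, local.expiry_cutoff) < 0, false)
  ]
}
```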

<a id="nestedatt--items--auth--mcp_oauth--refresh"></a>
### Nested Schema for `items.auth.mcp_oauth.refresh`

Read-Only:

- `client_id` (String) The OAuth client ID used when refreshing the access token.
- `resource` (String) OAuth resource indicator.
- `scope` (String) OAuth scope for the refresh request.
- `token_endpoint` (String, Sensitive) Token endpoint URL used to refresh the access token.
- `token_endpoint_auth` (Attributes) (see [below for nested schema](#nestedatt--items--auth--mcp_oauth--refresh--token_endpoint_auth))

<a id="nestedatt--items--auth--mcp_oauth--refresh--token_endpoint_auth"></a>
### Nested Schema for `items.auth.mcp_oauth.refresh.token_endpoint_auth`

Read-Only:

- `client_secret_basic` (Attributes) (see [below for nested schema](#nestedatt--items--auth--mcp_oauth--refresh--token_endpoint_auth--client_secret_basic))
- `client_secret_post` (Attributes) (see [below for nested schema](#nestedatt--items--auth--mcp_oauth--refresh--token_endpoint_auth--client_secret_post))
- `none` (Attributes) (see [below for nested schema](#nestedatt--items--auth--mcp_oauth--refresh--token_endpoint_auth--none))
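
These three attributes have no fields of their own, so the method in use can only be read from which one is present. A sketch, assuming at most one of them is non-null; the variable `vault_id`, the label `example`, and the output name are hypothetical.

```terraform
# Hypothetical input: the vault to inspect.
variable "vault_id" {
  type = string
}

data "anthropic_beta_vault_credentials" "example" {
  vault_id = var.vault_id
}

# Credential ID => token endpoint authentication method.
output "token_endpoint_auth_methods" {
  value = {
    for c in data.anthropic_beta_vault_credentials.example.items :
    c.id => one([
      # Assumption: at most one method is set; one() fails if several are.
      for method, config in c.auth.mcp_oauth.refresh.token_endpoint_auth :
      method if config != null
    ])
    # Skip credentials that have no refresh configuration.
    if try(c.auth.mcp_oauth.refresh.token_endpoint_auth, null) != null
  }
}
```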

<a id="nestedatt--items--auth--mcp_oauth--refresh--token_endpoint_auth--client_secret_basic"></a>
### Nested Schema for `items.auth.mcp_oauth.refresh.token_endpoint_auth.client_secret_basic`


<a id="nestedatt--items--auth--mcp_oauth--refresh--token_endpoint_auth--client_secret_post"></a>
### Nested Schema for `items.auth.mcp_oauth.refresh.token_endpoint_auth.client_secret_post`


<a id="nestedatt--items--auth--mcp_oauth--refresh--token_endpoint_auth--none"></a>
### Nested Schema for `items.auth.mcp_oauth.refresh.token_endpoint_auth.none`





<a id="nestedatt--items--auth--static_bearer"></a>
### Nested Schema for `items.auth.static_bearer`

Read-Only:

- `mcp_server_url` (String, Sensitive) URL of the MCP server this credential authenticates against.
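
Because `mcp_server_url` is sensitive, a root module output that exposes it must be marked sensitive too. A minimal sketch, assuming `static_bearer` is null for other kinds of credential; the variable `vault_id`, the label `example`, and the output name are hypothetical.

```terraform
# Hypothetical input: the vault to inspect.
variable "vault_id" {
  type = string
}

data "anthropic_beta_vault_credentials" "example" {
  vault_id = var.vault_id
}

# Credential ID => MCP server URL, for static bearer credentials.
output "static_bearer_server_urls" {
  value = {
    for c in data.anthropic_beta_vault_credentials.example.items :
    c.id => c.auth.static_bearer.mcp_server_url
    # Assumption: this attribute is null for other credential kinds.
    if try(c.auth.static_bearer, null) != null
  }

  # Required because the value contains a sensitive attribute.
  sensitive = true
}
```

The value is redacted in plan and apply output; `terraform output -json static_bearer_server_urls` prints it.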
