---
# generated by https://github.com/hashicorp/terraform-plugin-docs
page_title: "anthropic_beta_vaults Data Source - Anthropic"
subcategory: ""
description: |-
  
---

# anthropic_beta_vaults (Data Source)

Lists vaults, optionally including archived ones.

<!-- schema generated by tfplugindocs -->
## Schema

### Optional

- `betas` (List of String) Values to send in the `anthropic-beta` header, in addition to `managed-agents-2026-04-01` (always sent) and the provider's `betas`.
- `include_archived` (Boolean) Whether to include archived vaults in the results. Defaults to `false`.
- `max_items` (Number) Maximum number of items to fetch. If unset or 0, all items are fetched.
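
A minimal sketch of how these arguments might be combined, assuming the `anthropic` provider is already configured elsewhere in the module. The labels `active` and `capped`, the variable `extra_betas`, and the limit of `50` are hypothetical choices for illustration.

```terraform
# Assumption: the anthropic provider is configured elsewhere in this module.

# Hypothetical variable for any additional anthropic-beta header values.
variable "extra_betas" {
  type    = list(string)
  default = []
}

# Defaults only: archived vaults are excluded and all items are fetched.
data "anthropic_beta_vaults" "active" {}

# Include archived vaults and fetch at most 50 items (hypothetical limit).
data "anthropic_beta_vaults" "capped" {
  include_archived = true
  max_items        = 50

  # Sent in addition to managed-agents-2026-04-01 and the provider's betas.
  betas = var.extra_betas
}
```

Because `managed-agents-2026-04-01` is always sent, there is no need to list it in `extra_betas`.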

### Read-Only

- `items` (Attributes List) The vaults returned by the data source (see [below for nested schema](#nestedatt--items)).

<a id="nestedatt--items"></a>
### Nested Schema for `items`

Read-Only:

- `archived_at` (String) When the vault was archived. Null if not archived.
- `created_at` (String) When the vault was created, as an RFC 3339 timestamp.
- `display_name` (String) Human-readable name for the vault.
- `id` (String) The unique ID of the vault (`vlt_...`).
- `metadata` (Map of String) Arbitrary key-value metadata attached to the vault.
- `updated_at` (String) When the vault was last updated, as an RFC 3339 timestamp.
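
One way to consume these attributes is with `for` expressions over `items`. This sketch assumes a configured `anthropic` provider; the label `everything`, the output names, and the metadata key and value (`team` and `platform`) are hypothetical.

```terraform
# Assumption: the anthropic provider is configured elsewhere in this module.
data "anthropic_beta_vaults" "everything" {
  include_archived = true
}

locals {
  vaults = data.anthropic_beta_vaults.everything.items
}

# Map each unique vault ID to its human-readable name.
output "vault_names_by_id" {
  value = { for v in local.vaults : v.id => v.display_name }
}

# archived_at is null unless the vault has been archived.
output "archived_vault_ids" {
  value = [for v in local.vaults : v.id if v.archived_at != null]
}

# formatdate accepts RFC 3339 strings such as created_at.
output "vault_creation_dates" {
  value = { for v in local.vaults : v.id => formatdate("YYYY-MM-DD", v.created_at) }
}

# Hypothetical metadata key "team" and value "platform". try() falls back to
# null when the key is missing or metadata itself is null.
output "platform_vault_ids" {
  value = [for v in local.vaults : v.id if try(v.metadata["team"], null) == "platform"]
}
```

The maps are keyed by `id` rather than `display_name` because only `id` is documented as unique, and a duplicate key in a `for` expression is an error.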
