---
# generated by https://github.com/hashicorp/terraform-plugin-docs
page_title: "anthropic_beta_workspace Data Source - Anthropic"
subcategory: ""
description: |-
  A workspace, with the arguments that are still in beta. It's the same workspace that anthropic_workspace manages. This type adds inference_data_privacy, which attaches External Storage. Manage a workspace with one of the two types, not both.
  To move a workspace here from anthropic_workspace, add a removed block with lifecycle { destroy = false } for the old address and an import block for the new one. Before Terraform 1.7, run terraform state rm on the old address and terraform import on the new one. Changing only the type in the resource block doesn't move it. That plan fails while deletion_protection is on, and otherwise archives the workspace and creates another.
---

# anthropic_beta_workspace (Data Source)

A workspace, including the arguments that are still in beta. It's the same workspace that `anthropic_workspace` manages. This type adds `inference_data_privacy`, which attaches External Storage. Manage a given workspace with one of the two types, not both.

To move a workspace from `anthropic_workspace` to `anthropic_beta_workspace`, add a `removed` block with `lifecycle { destroy = false }` for the old address and an `import` block for the new one. On Terraform versions before 1.7, run `terraform state rm` on the old address and `terraform import` on the new one. Changing only the type in the `resource` block doesn't move the workspace: that plan fails while `deletion_protection` is on, and otherwise it archives the workspace and creates another.
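
A minimal sketch of that move on Terraform 1.7 or later, assuming the provider is already configured. The `example` labels and the `workspace_id` variable are hypothetical. It also assumes that the import ID is the workspace ID and that the resource takes `name` as an argument.

```terraform
# Hypothetical input: the ID of the workspace being moved.
variable "workspace_id" {
  type = string
}

# Replaces the old `resource "anthropic_workspace" "example"` block.
# Terraform drops the address from state without destroying the workspace.
removed {
  from = anthropic_workspace.example

  lifecycle {
    destroy = false
  }
}

# Assumption: the import ID is the workspace ID.
import {
  to = anthropic_beta_workspace.example
  id = var.workspace_id
}

# Assumption: `name` is an argument. Copy the arguments from the old block.
resource "anthropic_beta_workspace" "example" {
  name = "example"
}
```

Before applying, check that the plan shows an import and no destroy. With the same hypothetical labels, the pre-1.7 commands would be `terraform state rm anthropic_workspace.example` followed by `terraform import anthropic_beta_workspace.example <workspace_id>`.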



<!-- schema generated by tfplugindocs -->
## Schema

### Required

- `workspace_id` (String) ID of the Workspace.

### Optional

- `betas` (List of String) Values to send in the `anthropic-beta` header, in addition to the provider's `betas`.
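
A minimal sketch of reading a workspace with both arguments, assuming the provider is already configured. The `example` label, the variable, and the output names are hypothetical. The `efs-2026-10-01` value is the one that `inference_data_privacy` requires.

```terraform
# Hypothetical input: the ID of an existing workspace.
variable "workspace_id" {
  type = string
}

data "anthropic_beta_workspace" "example" {
  workspace_id = var.workspace_id

  # Sent in the anthropic-beta header, in addition to the provider's betas.
  betas = ["efs-2026-10-01"]
}

output "workspace_name" {
  value = data.anthropic_beta_workspace.example.name
}

output "inference_data_privacy" {
  value = data.anthropic_beta_workspace.example.inference_data_privacy
}
```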

### Read-Only

- `archived_at` (String) RFC 3339 datetime string indicating when the Workspace was archived, or `null` if the Workspace is not archived.
- `compartment_id` (String) Identifier for this Workspace's encryption compartment. When you configure an AWS KMS customer-managed encryption key (CMEK) that isn't bound to a user profile, reference this value in your KMS key-policy condition so the key is scoped to this compartment. On GCP and Azure, Anthropic enforces the compartment binding automatically, so you do not need to reference this value in your key configuration. See the CMEK integration guide for the required key configuration. Unless your organization is on Claude Platform on AWS, that configuration includes a separate value used during key validation. On Claude Platform on AWS there is no separate validation value: your organization's own key is validated against this Workspace's `compartment_id` when it is attached. If the key policy uses the compartment condition, add this value to the policy before attaching the key.
- `created_at` (String) RFC 3339 datetime string indicating when the Workspace was created.
- `data_residency` (Attributes) Data residency configuration. (see [below for nested schema](#nestedatt--data_residency))
- `display_color` (String) Hex color code representing the Workspace in the Anthropic Console.
- `external_key_id` (String) ID of the customer-managed encryption key (CMEK) configuration used for this Workspace. Setting this field requires CMEK to be enabled for your organization. When it is set, data stored for this Workspace is encrypted with the referenced key. Create key configurations with the External Keys API. On Claude Platform on AWS, the value for an AWS KMS key is the key's ARN, and your organization's own key must be a single-Region key in the same Region as the Workspace. If that key is outside the Workspace's AWS account, it can be attached only by updating an active Workspace. On that platform the key is validated against this Workspace when it is attached, so a key-policy problem is reported as an error on the request that attaches it. This field is write-once: after a key is attached to a Workspace, it cannot be detached or replaced. To rotate key material, rotate the underlying key in your cloud KMS; the `external_key_id` stays the same.
- `id` (String) ID of the Workspace.
- `inference_data_privacy` (Attributes) Where the Workspace's retained inference data and transcript copies go, and whether Anthropic's human review applies. Terraform reads this attribute only if you put `efs-2026-10-01` in `betas`. The attribute includes `safeguards_storage` even if your organization doesn't have External Storage enabled. Each of the other nested attributes has a value only if the corresponding feature is enabled. (see [below for nested schema](#nestedatt--inference_data_privacy))
- `name` (String) Name of the Workspace.
- `tags` (Map of String) User-defined tags as string key-value pairs. Keys may not begin with `anthropic`.
- `user_profile_id` (String) ID of the user profile attached to the Workspace, or `null` if it has none. Every inference request through a Workspace that has a user profile must name that profile.
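
One way to use these attributes is to fail early when the workspace is archived and to export the value a key configuration needs. This sketch assumes Terraform 1.2 or later (for `postcondition`). The labels, variable, and output name are hypothetical.

```terraform
# Hypothetical input: the ID of an existing workspace.
variable "workspace_id" {
  type = string
}

data "anthropic_beta_workspace" "example" {
  workspace_id = var.workspace_id

  lifecycle {
    postcondition {
      # archived_at is null while the workspace is not archived.
      condition     = self.archived_at == null
      error_message = "The workspace is archived."
    }
  }
}

# The value to reference in an AWS KMS key-policy condition.
output "compartment_id" {
  value = data.anthropic_beta_workspace.example.compartment_id
}
```

The key policy itself is left out because its required shape comes from the CMEK integration guide.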

<a id="nestedatt--data_residency"></a>
### Nested Schema for `data_residency`

Read-Only:

- `allowed_inference_geos` (List of String) Permitted inference geo values. The API value "unrestricted" means all geos are allowed; this attribute represents it as the one-element list `["unrestricted"]`.
- `default_inference_geo` (String) Default inference geo applied when requests omit the parameter. Available values: "global", "us".
- `workspace_geo` (String) Geographic region for workspace data storage. Immutable after creation. Available values: "us".
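
Because "unrestricted" arrives as a list element, a membership test has to handle it separately. A minimal sketch, assuming `data_residency` is not `null`; the labels, variables, and local names are hypothetical.

```terraform
# Hypothetical inputs.
variable "workspace_id" {
  type = string
}

variable "inference_geo" {
  type    = string
  default = "us"
}

data "anthropic_beta_workspace" "example" {
  workspace_id = var.workspace_id
}

locals {
  # Assumption: data_residency is not null.
  allowed_geos = data.anthropic_beta_workspace.example.data_residency.allowed_inference_geos
}

output "geo_is_allowed" {
  # True when all geos are allowed or the requested geo is listed.
  value = contains(local.allowed_geos, "unrestricted") || contains(local.allowed_geos, var.inference_geo)
}
```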


<a id="nestedatt--inference_data_privacy"></a>
### Nested Schema for `inference_data_privacy`

Read-Only:

- `human_review` (Attributes) The Workspace's human review setting. Human review is off only while its `type` is `disabled` and Anthropic's approval stands. (see [below for nested schema](#nestedatt--inference_data_privacy--human_review))
- `safeguards_storage` (Attributes) Where the data Anthropic's safeguards systems retain for the Workspace goes. `external` sends it to the External Storage that `external_storage_id` names. `internal` means no External Storage: it goes to Anthropic's storage or, on a cloud provider's platform, to that provider's storage. `none` means that the organization's zero data retention applies, even if External Storage is still attached. A recent change may not have taken effect yet. (see [below for nested schema](#nestedatt--inference_data_privacy--safeguards_storage))
- `transcripts_storage` (Attributes) Where copies of the Workspace's transcripts and its cases (Anthropic's safety findings about those transcripts) go. `external` sends them to the External Storage that `external_storage_id` names. `internal` means no External Storage, so no copies are made. A recent change may not have taken effect yet. (see [below for nested schema](#nestedatt--inference_data_privacy--transcripts_storage))

<a id="nestedatt--inference_data_privacy--human_review"></a>
### Nested Schema for `inference_data_privacy.human_review`

Read-Only:

- `type` (String) Available values: "disabled", "enabled".
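
`human_review` has a value only if the corresponding feature is enabled, so a direct reference to `type` can fail. A minimal sketch that guards the reference, assuming a missing value is represented as `null`; the labels, variable, and output name are hypothetical.

```terraform
# Hypothetical input: the ID of an existing workspace.
variable "workspace_id" {
  type = string
}

data "anthropic_beta_workspace" "example" {
  workspace_id = var.workspace_id
  betas        = ["efs-2026-10-01"]
}

output "human_review_setting" {
  # Assumption: human_review is null when the feature is not enabled.
  # try() returns null instead of failing on the null object.
  value = try(data.anthropic_beta_workspace.example.inference_data_privacy.human_review.type, null)
}
```

This reports the setting only. A value of "disabled" does not show whether Anthropic's approval still stands.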


<a id="nestedatt--inference_data_privacy--safeguards_storage"></a>
### Nested Schema for `inference_data_privacy.safeguards_storage`

Read-Only:

- `external` (Attributes) (see [below for nested schema](#nestedatt--inference_data_privacy--safeguards_storage--external))
- `internal` (Attributes) (see [below for nested schema](#nestedatt--inference_data_privacy--safeguards_storage--internal))
- `none` (Attributes) (see [below for nested schema](#nestedatt--inference_data_privacy--safeguards_storage--none))
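
The three attributes above can be read as alternatives. This sketch turns them into a single string, assuming that at most one of them is non-`null` at a time. The labels, variable, and local names are hypothetical.

```terraform
# Hypothetical input: the ID of an existing workspace.
variable "workspace_id" {
  type = string
}

data "anthropic_beta_workspace" "example" {
  workspace_id = var.workspace_id
  betas        = ["efs-2026-10-01"]
}

locals {
  safeguards = data.anthropic_beta_workspace.example.inference_data_privacy.safeguards_storage
}

output "safeguards_storage_mode" {
  # Assumption: at most one of external, internal, and none is non-null.
  # one() returns that attribute's name, or null if none of them is set.
  value = one([for mode, value in local.safeguards : mode if value != null])
}
```

`one()` raises an error if more than one attribute is set, so a wrong assumption shows up as a failure instead of a misleading value.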

<a id="nestedatt--inference_data_privacy--safeguards_storage--external"></a>
### Nested Schema for `inference_data_privacy.safeguards_storage.external`

Read-Only:

- `external_storage_id` (String) The External Storage ID, which starts with `estrg_`. Through Claude Platform on AWS, storage whose `provider_config.type` is `aws` has its bucket ARN as its ID instead: `arn:<partition>:s3:::<bucket_name>`, where `<partition>` is the partition of the bucket's region.
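
Since the ID can take either form, a configuration that needs the bucket name has to check for the ARN form first. A minimal sketch, assuming `external` is `null` when External Storage isn't used; the labels, variable, and local names are hypothetical.

```terraform
# Hypothetical input: the ID of an existing workspace.
variable "workspace_id" {
  type = string
}

data "anthropic_beta_workspace" "example" {
  workspace_id = var.workspace_id
  betas        = ["efs-2026-10-01"]
}

locals {
  # Assumption: external is null when External Storage isn't used.
  storage_id = try(
    data.anthropic_beta_workspace.example.inference_data_privacy.safeguards_storage.external.external_storage_id,
    null
  )
}

output "bucket_name" {
  # Captures <bucket_name> from arn:<partition>:s3:::<bucket_name>.
  # Null for an estrg_ ID or a null ID, because regex() fails and try() falls back.
  value = try(regex("^arn:[^:]+:s3:::(.+)$", local.storage_id)[0], null)
}
```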


<a id="nestedatt--inference_data_privacy--safeguards_storage--internal"></a>
### Nested Schema for `inference_data_privacy.safeguards_storage.internal`


<a id="nestedatt--inference_data_privacy--safeguards_storage--none"></a>
### Nested Schema for `inference_data_privacy.safeguards_storage.none`



<a id="nestedatt--inference_data_privacy--transcripts_storage"></a>
### Nested Schema for `inference_data_privacy.transcripts_storage`

Read-Only:

- `external` (Attributes) (see [below for nested schema](#nestedatt--inference_data_privacy--transcripts_storage--external))
- `internal` (Attributes) (see [below for nested schema](#nestedatt--inference_data_privacy--transcripts_storage--internal))
- `none` (Attributes) (see [below for nested schema](#nestedatt--inference_data_privacy--transcripts_storage--none))
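
Because a recent change may not have taken effect yet, a warning can suit this attribute better than a hard failure. A minimal sketch using a `check` block, assuming Terraform 1.5 or later and that `external` is `null` when External Storage isn't used. The labels and variables are hypothetical.

```terraform
# Hypothetical inputs.
variable "workspace_id" {
  type = string
}

variable "expected_storage_id" {
  type = string
}

data "anthropic_beta_workspace" "example" {
  workspace_id = var.workspace_id
  betas        = ["efs-2026-10-01"]
}

locals {
  # Assumption: external is null when External Storage isn't used.
  transcripts_storage_id = try(
    data.anthropic_beta_workspace.example.inference_data_privacy.transcripts_storage.external.external_storage_id,
    null
  )
}

# A failed assertion in a check block is a warning; it doesn't stop the run.
check "transcripts_storage" {
  assert {
    condition     = local.transcripts_storage_id == var.expected_storage_id
    error_message = "Transcript copies are not going to the expected External Storage."
  }
}
```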

<a id="nestedatt--inference_data_privacy--transcripts_storage--external"></a>
### Nested Schema for `inference_data_privacy.transcripts_storage.external`

Read-Only:

- `external_storage_id` (String) The External Storage ID, which starts with `estrg_`. Through Claude Platform on AWS, storage whose `provider_config.type` is `aws` has its bucket ARN as its ID instead: `arn:<partition>:s3:::<bucket_name>`, where `<partition>` is the partition of the bucket's region.


<a id="nestedatt--inference_data_privacy--transcripts_storage--internal"></a>
### Nested Schema for `inference_data_privacy.transcripts_storage.internal`


<a id="nestedatt--inference_data_privacy--transcripts_storage--none"></a>
### Nested Schema for `inference_data_privacy.transcripts_storage.none`
