---
# generated by https://github.com/hashicorp/terraform-plugin-docs
page_title: "anthropic_beta_workspaces Data Source - Anthropic"
subcategory: ""
description: |-
  
---

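# anthropic_beta_workspaces (Data Source)

Lists the Workspaces the caller can see, optionally filtered by Workspace ID or attached user profile.
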
<!-- schema generated by tfplugindocs -->
## Schema

### Optional

- `betas` (List of String) Values to send in the `anthropic-beta` header, in addition to the provider's `betas`.
- `ids` (List of String) Return only the Workspaces with these IDs (at most 100). `include_archived` and `include_default` still apply, and IDs of Workspaces the caller can't list are left out. An empty list matches nothing.
- `include_archived` (Boolean) Whether to include archived Workspaces in the response.
- `include_default` (Boolean) Whether to include the organization's default Workspace in the response.
- `max_items` (Number) Maximum number of items to fetch. If unset or 0, all items are fetched.
- `user_profile_ids` (List of String) Return only the Workspaces that have one of these user profiles (`uprof_...`) attached (at most 10 IDs). An empty list matches nothing. With this filter the API doesn't accept `before_id` and pages forward with `after_id`; neither parameter is an argument of this data source.
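
A minimal sketch of how these filters might be combined, assuming the Anthropic provider is already configured. The variable names (`workspace_ids`, `user_profile_ids`) and the data source label `filtered` are hypothetical.

```terraform
# Hypothetical input. null leaves the filter unset; [] would match nothing.
variable "workspace_ids" {
  type    = list(string)
  default = null

  validation {
    condition     = var.workspace_ids == null ? true : length(var.workspace_ids) <= 100
    error_message = "At most 100 Workspace IDs are accepted."
  }
}

# Hypothetical input. Same null versus [] distinction as workspace_ids.
variable "user_profile_ids" {
  type    = list(string)
  default = null

  validation {
    condition     = var.user_profile_ids == null ? true : length(var.user_profile_ids) <= 10
    error_message = "At most 10 user profile IDs are accepted."
  }
}

data "anthropic_beta_workspaces" "filtered" {
  ids              = var.workspace_ids
  user_profile_ids = var.user_profile_ids

  # Both flags still apply when `ids` is set.
  include_archived = true
  include_default  = true

  # Stop after 50 items; unset or 0 fetches everything.
  max_items = 50
}
```

The variables default to `null` rather than `[]` because Terraform treats a `null` argument as omitted, while an empty list is a filter that matches no Workspace.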

### Read-Only

- `items` (Attributes List) The Workspaces returned by the data source. (see [below for nested schema](#nestedatt--items))
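
One way to consume `items` is to turn the list into a map, sketched here assuming a configured provider. The label `listing` and the output name are hypothetical.

```terraform
data "anthropic_beta_workspaces" "listing" {}

# Hypothetical output: Workspace ID => Workspace name.
output "workspace_names_by_id" {
  value = {
    for ws in data.anthropic_beta_workspaces.listing.items : ws.id => ws.name
  }
}
```

The map is keyed by `id` because a `for` expression that builds a map fails on duplicate keys, and this page does not state that names are unique.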

<a id="nestedatt--items"></a>
### Nested Schema for `items`

Read-Only:

- `archived_at` (String) RFC 3339 datetime string indicating when the Workspace was archived, or `null` if the Workspace is not archived.
- `compartment_id` (String) Identifier for this Workspace's encryption compartment. When you configure an AWS KMS customer-managed encryption key (CMEK) that isn't bound to a user profile, reference this value in your KMS key-policy condition so the key is scoped to this compartment. On GCP and Azure, Anthropic enforces the compartment binding automatically, so you do not need to reference this value in your key configuration. See the CMEK integration guide for the required key configuration. Unless your organization is on Claude Platform on AWS, that configuration includes a separate value used during key validation. On Claude Platform on AWS there is no separate validation value: your organization's own key is validated against this Workspace's `compartment_id` when the key is attached. If the key policy uses the compartment condition, add this value to the policy before attaching the key.
- `created_at` (String) RFC 3339 datetime string indicating when the Workspace was created.
- `data_residency` (Attributes) Data residency configuration. (see [below for nested schema](#nestedatt--items--data_residency))
- `display_color` (String) Hex color code representing the Workspace in the Anthropic Console.
- `external_key_id` (String) ID of the customer-managed encryption key (CMEK) configuration this Workspace uses. Attaching a key requires CMEK to be enabled for your organization. When set, data stored for this Workspace is encrypted with the referenced key. Create key configurations with the External Keys API. On Claude Platform on AWS, the value for an AWS KMS key is the key's ARN, and your organization's own key must be a single-Region key in the same Region as the Workspace. If that key is outside the Workspace's AWS account, it can be attached only by updating an active Workspace. On that platform the key is validated against this Workspace when it is attached, so a key-policy problem is reported as an error on the request that attaches it. This field is write-once: after a key is attached to a Workspace, it cannot be detached or replaced. To rotate key material, rotate the underlying key in your cloud KMS; the `external_key_id` stays the same.
- `id` (String) ID of the Workspace.
- `inference_data_privacy` (Attributes) Where the Workspace's retained inference data and transcript copies go, and whether Anthropic's human review applies. Terraform reads this attribute only if you put `efs-2026-10-01` in `betas`. The attribute includes `safeguards_storage` even if your organization doesn't have External Storage enabled. Each of the other nested attributes has a value only if the corresponding feature is enabled. (see [below for nested schema](#nestedatt--items--inference_data_privacy))
- `name` (String) Name of the Workspace.
- `tags` (Map of String) User-defined tags as string key-value pairs. Keys may not begin with `anthropic`.
- `user_profile_id` (String) ID of the user profile attached to the Workspace, or `null` if it has none. Every inference request through a Workspace that has a user profile must name that profile.
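
The sketch below selects active Workspaces by tag and collects the `compartment_id` of those that have no user profile, which could feed an AWS KMS key-policy condition. The `env = "prod"` tag, the local name, and the output name are hypothetical; the policy condition itself is left to the CMEK integration guide.

```terraform
data "anthropic_beta_workspaces" "cmek" {
  include_archived = true
}

locals {
  # Active Workspaces carrying the hypothetical tag env = "prod".
  # try() yields null when tags are null or the key is missing.
  active_prod = [
    for ws in data.anthropic_beta_workspaces.cmek.items : ws
    if ws.archived_at == null && try(ws.tags["env"], null) == "prod"
  ]
}

# Workspace ID => compartment ID, limited to Workspaces with no user profile.
output "compartments_without_profile" {
  value = {
    for ws in local.active_prod : ws.id => ws.compartment_id
    if ws.user_profile_id == null
  }
}
```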

<a id="nestedatt--items--data_residency"></a>
### Nested Schema for `items.data_residency`

Read-Only:

- `allowed_inference_geos` (List of String) Permitted inference geo values. `unrestricted` means all geos are allowed. In this attribute, the API value "unrestricted" appears as the one-element list `["unrestricted"]`.
- `default_inference_geo` (String) Default inference geo applied when requests omit the parameter.
Available values: "global", "us".
- `workspace_geo` (String) Geographic region for Workspace data storage. Immutable after creation.
Available values: "us".
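
A possible way to find Workspaces with no geo restriction, assuming a configured provider. The label `residency` and the output name are hypothetical.

```terraform
data "anthropic_beta_workspaces" "residency" {}

# Hypothetical output: IDs of Workspaces that allow inference in every geo.
# try() returns false if data_residency or the list is null.
output "unrestricted_workspace_ids" {
  value = [
    for ws in data.anthropic_beta_workspaces.residency.items : ws.id
    if try(contains(ws.data_residency.allowed_inference_geos, "unrestricted"), false)
  ]
}
```

`contains` is used instead of `== ["unrestricted"]` because that literal is a tuple, and Terraform's equality operator does not treat a tuple and a `list(string)` as equal.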


<a id="nestedatt--items--inference_data_privacy"></a>
### Nested Schema for `items.inference_data_privacy`

Read-Only:

- `human_review` (Attributes) The Workspace's human review setting. Human review is off only while this is `disabled` and Anthropic's approval stands. (see [below for nested schema](#nestedatt--items--inference_data_privacy--human_review))
- `safeguards_storage` (Attributes) Destination for the data that Anthropic's safeguards systems retain for the Workspace. `external` sends it to the External Storage that `external_storage_id` names. `internal` means no External Storage: the data goes to Anthropic's storage or, on a cloud provider's platform, to that provider's storage. `none` means that the organization's zero data retention applies, even if External Storage is still attached. A recent change may not have taken effect yet. (see [below for nested schema](#nestedatt--items--inference_data_privacy--safeguards_storage))
- `transcripts_storage` (Attributes) Where copies of the Workspace's transcripts and its cases (Anthropic's safety findings about those transcripts) go. `external` sends them to the External Storage that `external_storage_id` names. `internal` means no External Storage, so no copies are made. A recent change may not have taken effect yet. (see [below for nested schema](#nestedatt--items--inference_data_privacy--transcripts_storage))
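
These attributes are read only when the `efs-2026-10-01` beta is requested. A minimal sketch, assuming a configured provider; the label `privacy` and the output name are hypothetical.

```terraform
data "anthropic_beta_workspaces" "privacy" {
  # Required for Terraform to read inference_data_privacy.
  betas = ["efs-2026-10-01"]
}

# Hypothetical output: Workspace ID => full privacy settings object.
output "privacy_by_workspace" {
  value = {
    for ws in data.anthropic_beta_workspaces.privacy.items :
    ws.id => ws.inference_data_privacy
  }
}
```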

<a id="nestedatt--items--inference_data_privacy--human_review"></a>
### Nested Schema for `items.inference_data_privacy.human_review`

Read-Only:

- `type` (String) The human review setting. Available values: "disabled", "enabled".
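
A sketch that lists Workspaces whose setting is `disabled`, assuming `human_review` is `null` when the feature is not enabled. The label `review` and the output name are hypothetical.

```terraform
data "anthropic_beta_workspaces" "review" {
  betas = ["efs-2026-10-01"]
}

# Hypothetical output. Assumption: human_review is null when the feature is
# not enabled, so try() guards the nested access.
output "human_review_disabled_ids" {
  value = [
    for ws in data.anthropic_beta_workspaces.review.items : ws.id
    if try(ws.inference_data_privacy.human_review.type, null) == "disabled"
  ]
}
```

The result reflects the setting only. Human review is off for these Workspaces only while Anthropic's approval also stands, and this schema has no attribute for that approval.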


<a id="nestedatt--items--inference_data_privacy--safeguards_storage"></a>
### Nested Schema for `items.inference_data_privacy.safeguards_storage`

Read-Only:

- `external` (Attributes) (see [below for nested schema](#nestedatt--items--inference_data_privacy--safeguards_storage--external))
- `internal` (Attributes) (see [below for nested schema](#nestedatt--items--inference_data_privacy--safeguards_storage--internal))
- `none` (Attributes) (see [below for nested schema](#nestedatt--items--inference_data_privacy--safeguards_storage--none))

<a id="nestedatt--items--inference_data_privacy--safeguards_storage--external"></a>
### Nested Schema for `items.inference_data_privacy.safeguards_storage.external`

Read-Only:

- `external_storage_id` (String) The External Storage ID, which starts with `estrg_`. On Claude Platform on AWS, storage whose `provider_config.type` is `aws` uses its bucket ARN as its ID instead: `arn:<partition>:s3:::<bucket_name>`, where `<partition>` is the partition of the bucket's region.
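
Because the ID has two possible formats, a configuration that needs the bucket name has to match the ARN form first. A sketch under that reading; the label `storage`, the locals, and the output name are hypothetical.

```terraform
data "anthropic_beta_workspaces" "storage" {
  betas = ["efs-2026-10-01"]
}

locals {
  # Matches arn:<partition>:s3:::<bucket_name> and captures the bucket name.
  bucket_arn_pattern = "^arn:[^:]+:s3:::(.+)$"

  # Workspace ID => storage ID, or null when storage is not external.
  safeguards_storage_ids = {
    for ws in data.anthropic_beta_workspaces.storage.items :
    ws.id => try(ws.inference_data_privacy.safeguards_storage.external.external_storage_id, null)
  }
}

# Hypothetical output. Null values and estrg_ IDs fail the match and are skipped.
output "safeguards_buckets" {
  value = {
    for id, storage_id in local.safeguards_storage_ids :
    id => regex(local.bucket_arn_pattern, storage_id)[0]
    if can(regex(local.bucket_arn_pattern, storage_id))
  }
}
```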


<a id="nestedatt--items--inference_data_privacy--safeguards_storage--internal"></a>
### Nested Schema for `items.inference_data_privacy.safeguards_storage.internal`


<a id="nestedatt--items--inference_data_privacy--safeguards_storage--none"></a>
### Nested Schema for `items.inference_data_privacy.safeguards_storage.none`



<a id="nestedatt--items--inference_data_privacy--transcripts_storage"></a>
### Nested Schema for `items.inference_data_privacy.transcripts_storage`

Read-Only:

- `external` (Attributes) (see [below for nested schema](#nestedatt--items--inference_data_privacy--transcripts_storage--external))
- `internal` (Attributes) (see [below for nested schema](#nestedatt--items--inference_data_privacy--transcripts_storage--internal))
- `none` (Attributes) (see [below for nested schema](#nestedatt--items--inference_data_privacy--transcripts_storage--none))
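
A sketch that reports which Workspaces copy transcripts to External Storage. `transcripts_storage` has a value only if the corresponding feature is enabled. The label `transcripts` and the output name are hypothetical.

```terraform
data "anthropic_beta_workspaces" "transcripts" {
  betas = ["efs-2026-10-01"]
}

# Hypothetical output: Workspace ID => External Storage ID for transcript copies.
# Workspaces without an External Storage ID are left out.
output "transcript_destinations" {
  value = {
    for ws in data.anthropic_beta_workspaces.transcripts.items :
    ws.id => ws.inference_data_privacy.transcripts_storage.external.external_storage_id
    if try(ws.inference_data_privacy.transcripts_storage.external.external_storage_id, null) != null
  }
}
```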

<a id="nestedatt--items--inference_data_privacy--transcripts_storage--external"></a>
### Nested Schema for `items.inference_data_privacy.transcripts_storage.external`

Read-Only:

- `external_storage_id` (String) The External Storage ID, which starts with `estrg_`. On Claude Platform on AWS, storage whose `provider_config.type` is `aws` uses its bucket ARN as its ID instead: `arn:<partition>:s3:::<bucket_name>`, where `<partition>` is the partition of the bucket's region.


<a id="nestedatt--items--inference_data_privacy--transcripts_storage--internal"></a>
### Nested Schema for `items.inference_data_privacy.transcripts_storage.internal`


<a id="nestedatt--items--inference_data_privacy--transcripts_storage--none"></a>
### Nested Schema for `items.inference_data_privacy.transcripts_storage.none`
