---
# generated by https://github.com/hashicorp/terraform-plugin-docs
page_title: "anthropic_compliance_settings Data Source - Anthropic"
subcategory: ""
description: |-
  Whether the Compliance API is turned on for the organization.
---

# anthropic_compliance_settings (Data Source)

Whether the Compliance API is turned on for the organization.
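
## Example Usage

A minimal sketch of reading the data source and exposing its `state` attribute. The schema lists only read-only attributes, so the block takes no arguments. The label `current` and the output name `compliance_state` are hypothetical, and the Anthropic provider is assumed to be configured elsewhere in the module.

```terraform
# Assumption: the Anthropic provider is already configured in this module.
# "current" is a hypothetical label chosen for this example.
data "anthropic_compliance_settings" "current" {}

# Hypothetical output name; exposes the read-only `state` object as-is.
output "compliance_state" {
  description = "Compliance API state for the organization."
  value       = data.anthropic_compliance_settings.current.state
}
```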



<!-- schema generated by tfplugindocs -->
## Schema

### Read-Only

- `state` (Attributes) Whether the Compliance API is enabled for this organization. (see [below for nested schema](#nestedatt--state))

<a id="nestedatt--state"></a>
### Nested Schema for `state`

Read-Only:

- `disabled` (Attributes) (see [below for nested schema](#nestedatt--state--disabled))
- `enabled` (Attributes) (see [below for nested schema](#nestedatt--state--enabled))
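
Because `disabled` and `enabled` are nested objects rather than booleans, a configuration has to derive a true/false value from them. The `anthropic_compliance_settings` resource writes the setting as `state = { enabled = {} }` or `state = { disabled = {} }`, and neither nested object has attributes of its own, so the following sketch checks which one is non-null. The label `required` and the names `compliance_api_enabled` and `compliance_status` are hypothetical, and `postcondition` needs Terraform 1.2 or later.

```terraform
# Assumption: the Anthropic provider is already configured in this module.
# "required" is a hypothetical label chosen for this example.
data "anthropic_compliance_settings" "required" {
  lifecycle {
    postcondition {
      # Passes when the `enabled` object is present.
      condition     = self.state.enabled != null
      error_message = "The Compliance API must be enabled for this organization."
    }
  }
}

locals {
  # Hypothetical helper: true when the `enabled` object is present.
  compliance_api_enabled = data.anthropic_compliance_settings.required.state.enabled != null
}

# Hypothetical output: renders the derived boolean as a string.
output "compliance_status" {
  value = local.compliance_api_enabled ? "enabled" : "disabled"
}
```

The `postcondition` makes Terraform report an error when the check fails; drop the `lifecycle` block to read the setting without enforcing it.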

<a id="nestedatt--state--disabled"></a>
### Nested Schema for `state.disabled`

No attributes are listed for this nested schema.

<a id="nestedatt--state--enabled"></a>
### Nested Schema for `state.enabled`

No attributes are listed for this nested schema.
