---
# generated by https://github.com/hashicorp/terraform-plugin-docs
page_title: "anthropic_effective_spend_limits Data Source - Anthropic"
subcategory: ""
description: |-
  Reports each member's effective spend limit and period-to-date spend, per limit period.
---

# anthropic_effective_spend_limits (Data Source)

Reports each member's effective spend limit and period-to-date spend, per limit period.
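
## Example Usage

A minimal sketch that reads the full report, assuming the `anthropic` provider is already configured in the module. The label `all` and the output name are hypothetical.

```terraform
# Assumes the anthropic provider is configured elsewhere in this module.
# "all" is a hypothetical label. With no arguments set, every item is fetched.
data "anthropic_effective_spend_limits" "all" {}

# Hypothetical output exposing the raw rows.
output "effective_spend_limits" {
  value = data.anthropic_effective_spend_limits.all.items
}
```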





<!-- schema generated by tfplugindocs -->
## Schema

### Optional

- `max_items` (Number) Maximum number of items to fetch. If unset or 0, all items are fetched.
- `period` (List of String) Restrict the report to these limit periods. Omit to return one row for each period in which a member resolves a spend limit. An empty list matches nothing.
- `user_ids` (List of String) Restrict the report to these members, by tagged user ID (`user_...`). At most 100 entries. An empty list matches nothing.
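
Because an empty list matches nothing, an optional filter should default to `null` (which Terraform treats as an omitted argument) rather than `[]`. The sketch below shows one way to do that. It assumes `period` accepts the same values as `items.period` and that omitting `user_ids` leaves the report unfiltered by member; the variable name, label, and `max_items` value are hypothetical.

```terraform
# Hypothetical variable. null omits the filter; [] would match nothing.
variable "member_ids" {
  type    = list(string)
  default = null

  validation {
    # user_ids accepts at most 100 entries.
    condition     = var.member_ids == null ? true : length(var.member_ids) <= 100
    error_message = "At most 100 user IDs are allowed."
  }
}

data "anthropic_effective_spend_limits" "monthly" {
  # Assumption: the filter accepts the values listed for items.period.
  period = ["monthly"]

  # Assumption: null returns rows for all members.
  user_ids = var.member_ids

  # Illustrative cap; unset or 0 fetches all items.
  max_items = 500
}
```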

### Read-Only

- `items` (Attributes List) The items returned by the data source. (see [below for nested schema](#nestedatt--items))

<a id="nestedatt--items"></a>
### Nested Schema for `items`

Read-Only:

- `actor` (Attributes) (see [below for nested schema](#nestedatt--items--actor))
- `amount` (String) Effective limit amount, as a non-negative integer decimal string in the minor unit of `currency` (cents for USD). `null` means no limit applies for this row's `period`. Each period resolves independently, so another period may still cap this member.
- `auto_raise` (Attributes) The `auto_raise` of the limit that `spend_limit_id` identifies: `null` unless `source` is the member's own per-user limit (type `user`) and that limit has an automatic raise. (see [below for nested schema](#nestedatt--items--auto_raise))
- `currency` (String) ISO 4217 code of the organization's billing currency; the unit for `amount` and `period_to_date_spend`.
- `period` (String) The period for which this row's effective limit and spend are reported. Available values: "daily", "monthly", "weekly".
- `period_to_date_spend` (String) The member's spend so far in the current period, as a non-negative decimal string in the minor unit of `currency` (cents for USD). May carry fractional minor units up to three decimal places (e.g. `"12050.5"`) because metered usage is not rounded to whole cents. Reads as `"0"` when the spend reading is temporarily unavailable.
- `scope` (Attributes) (see [below for nested schema](#nestedatt--items--scope))
- `source` (Attributes) (see [below for nested schema](#nestedatt--items--source))
- `spend_limit_id` (String)
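
Both monetary attributes are strings in minor units, and `amount` may be `null`. A minimal sketch of converting them to major units and computing the remaining headroom, assuming a currency with 100 minor units per major unit (such as USD); the label, local names, and output name are hypothetical.

```terraform
data "anthropic_effective_spend_limits" "usage" {}

locals {
  # Assumption: 100 minor units per major unit (cents for USD).
  minor_per_major = 100

  usage = [
    for item in data.anthropic_effective_spend_limits.usage.items : {
      spend_limit_id = item.spend_limit_id
      period         = item.period
      currency       = item.currency

      # Spend may be fractional, e.g. "12050.5" cents is 120.505 USD.
      spent = tonumber(item.period_to_date_spend) / local.minor_per_major

      # Keep null when no limit applies for this period.
      limit = item.amount == null ? null : tonumber(item.amount) / local.minor_per_major

      # Clamp at zero in case spend has passed the limit.
      remaining = (
        item.amount == null
        ? null
        : max(0, tonumber(item.amount) - tonumber(item.period_to_date_spend)) / local.minor_per_major
      )
    }
  ]
}

output "usage" {
  value = local.usage
}
```

Since `period_to_date_spend` also reads as `"0"` when the reading is unavailable, `remaining` can overstate the real headroom in that case.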

<a id="nestedatt--items--actor"></a>
### Nested Schema for `items.actor`

Read-Only:

- `scoped_api_key_actor` (Attributes) (see [below for nested schema](#nestedatt--items--actor--scoped_api_key_actor))
- `user_actor` (Attributes) The `user_actor` actor type. (see [below for nested schema](#nestedatt--items--actor--user_actor))

<a id="nestedatt--items--actor--scoped_api_key_actor"></a>
### Nested Schema for `items.actor.scoped_api_key_actor`

Read-Only:

- `scoped_api_key_id` (String)


<a id="nestedatt--items--actor--user_actor"></a>
### Nested Schema for `items.actor.user_actor`

Read-Only:

- `deleted` (Boolean) `true` only when the underlying account has been deleted.
- `email_address` (String) The user's email address. `null` when the account is unavailable or has been deleted.
- `name` (String) The user's current display name. `null` when the account is unavailable, has been deleted, or has no name set.
- `user_id` (String) Tagged ID of the user.
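
Because `name` and `email_address` can be null, a display label needs a fallback. A minimal sketch, assuming exactly one of `user_actor` and `scoped_api_key_actor` is non-null on each row; the label and output name are hypothetical.

```terraform
data "anthropic_effective_spend_limits" "actors" {}

output "actor_labels" {
  value = [
    for item in data.anthropic_effective_spend_limits.actors.items : (
      # Assumption: exactly one actor variant is non-null per row.
      item.actor.user_actor != null
      # coalesce returns the first value that is neither null nor empty.
      ? coalesce(
        item.actor.user_actor.name,
        item.actor.user_actor.email_address,
        item.actor.user_actor.user_id,
      )
      : item.actor.scoped_api_key_actor.scoped_api_key_id
    )
  ]
}
```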



<a id="nestedatt--items--auto_raise"></a>
### Nested Schema for `items.auto_raise`

Read-Only:

- `expires_at` (String) RFC 3339 datetime at which the raise expires: the start of the limit's next period. The limit keeps the raised amount until Anthropic reverts it some time later, so this can be in the past.
- `reverts_to` (Attributes) What the revert does: restore the member's earlier per-user amount, or remove this limit so an inherited one applies again. (see [below for nested schema](#nestedatt--items--auto_raise--reverts_to))
- `spend_limit_increase_request_id` (String) Tagged ID (`slir_...`) of the spend-limit increase request whose automatic approval set this limit.
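
Since `expires_at` can be in the past, a row may hold a raise that has expired but has not yet been reverted. A minimal sketch of listing those raises, assuming Terraform 1.5 or later for `plantimestamp`; the label, local name, and output name are hypothetical.

```terraform
data "anthropic_effective_spend_limits" "raises" {}

locals {
  # Drop rows without an automatic raise before reading nested attributes.
  raises = [
    for item in data.anthropic_effective_spend_limits.raises.items :
    item.auto_raise if item.auto_raise != null
  ]
}

# Assumption: Terraform 1.5+ (plantimestamp).
output "raises_pending_revert" {
  value = [
    for raise in local.raises : raise.spend_limit_increase_request_id
    # timecmp returns -1 when the first timestamp is earlier than the second.
    if timecmp(raise.expires_at, plantimestamp()) < 0
  ]
}
```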

<a id="nestedatt--items--auto_raise--reverts_to"></a>
### Nested Schema for `items.auto_raise.reverts_to`

Read-Only:

- `amount` (Attributes) The `amount` variant: the revert restores the member's earlier per-user amount. (see [below for nested schema](#nestedatt--items--auto_raise--reverts_to--amount))
- `inherited` (Attributes) The `inherited` variant: the revert removes this limit so an inherited one applies again. (see [below for nested schema](#nestedatt--items--auto_raise--reverts_to--inherited))
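
One way to summarize what each raise reverts to, assuming exactly one of `amount` and `inherited` is non-null; the label, output name, and the `"inherited"` placeholder string are hypothetical.

```terraform
data "anthropic_effective_spend_limits" "reverts" {}

output "revert_targets" {
  value = [
    for item in data.anthropic_effective_spend_limits.reverts.items : {
      spend_limit_id = item.spend_limit_id

      # Assumption: a null amount variant means the inherited variant is set.
      reverts_to = (
        item.auto_raise.reverts_to.amount != null
        ? item.auto_raise.reverts_to.amount.amount # earlier limit, in minor units
        : "inherited"                              # hypothetical placeholder
      )
    }
    # Only rows with an automatic raise have a revert target.
    if item.auto_raise != null
  ]
}
```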

<a id="nestedatt--items--auto_raise--reverts_to--amount"></a>
### Nested Schema for `items.auto_raise.reverts_to.amount`

Read-Only:

- `amount` (String) The per-user limit the member had before the raise, as a non-negative integer decimal string in the minor unit of the limit's `currency`.


<a id="nestedatt--items--auto_raise--reverts_to--inherited"></a>
### Nested Schema for `items.auto_raise.reverts_to.inherited`




<a id="nestedatt--items--scope"></a>
### Nested Schema for `items.scope`

Read-Only:

- `organization` (Attributes) (see [below for nested schema](#nestedatt--items--scope--organization))
- `organization_service` (Attributes) (see [below for nested schema](#nestedatt--items--scope--organization_service))
- `rbac_group` (Attributes) (see [below for nested schema](#nestedatt--items--scope--rbac_group))
- `seat_tier` (Attributes) (see [below for nested schema](#nestedatt--items--scope--seat_tier))
- `usage_tier` (Attributes) The `usage_tier` scope type. (see [below for nested schema](#nestedatt--items--scope--usage_tier))
- `user` (Attributes) The `user` scope type. (see [below for nested schema](#nestedatt--items--scope--user))
- `workspace` (Attributes) The `workspace` scope type. (see [below for nested schema](#nestedatt--items--scope--workspace))

<a id="nestedatt--items--scope--organization"></a>
### Nested Schema for `items.scope.organization`


<a id="nestedatt--items--scope--organization_service"></a>
### Nested Schema for `items.scope.organization_service`

Read-Only:

- `service` (String)


<a id="nestedatt--items--scope--rbac_group"></a>
### Nested Schema for `items.scope.rbac_group`

Read-Only:

- `rbac_group_id` (String)


<a id="nestedatt--items--scope--seat_tier"></a>
### Nested Schema for `items.scope.seat_tier`

Read-Only:

- `seat_tier` (String)


<a id="nestedatt--items--scope--usage_tier"></a>
### Nested Schema for `items.scope.usage_tier`


<a id="nestedatt--items--scope--user"></a>
### Nested Schema for `items.scope.user`

Read-Only:

- `user_id` (String) Tagged ID of the member the spend limit applies to.


<a id="nestedatt--items--scope--workspace"></a>
### Nested Schema for `items.scope.workspace`

Read-Only:

- `workspace_id` (String) Tagged ID of the workspace the spend limit applies to.



<a id="nestedatt--items--source"></a>
### Nested Schema for `items.source`

Read-Only:

- `organization` (Attributes) (see [below for nested schema](#nestedatt--items--source--organization))
- `organization_service` (Attributes) (see [below for nested schema](#nestedatt--items--source--organization_service))
- `rbac_group` (Attributes) (see [below for nested schema](#nestedatt--items--source--rbac_group))
- `seat_tier` (Attributes) (see [below for nested schema](#nestedatt--items--source--seat_tier))
- `usage_tier` (Attributes) The `usage_tier` scope type. (see [below for nested schema](#nestedatt--items--source--usage_tier))
- `user` (Attributes) The `user` scope type. (see [below for nested schema](#nestedatt--items--source--user))
- `workspace` (Attributes) The `workspace` scope type. (see [below for nested schema](#nestedatt--items--source--workspace))
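
A `source` of type `user` marks the member's own per-user limit. A minimal sketch of listing those rows, assuming `source.user` is non-null only for that type; the label and output name are hypothetical.

```terraform
data "anthropic_effective_spend_limits" "sources" {}

output "per_user_limits" {
  value = [
    for item in data.anthropic_effective_spend_limits.sources.items : {
      user_id = item.source.user.user_id
      period  = item.period
      amount  = item.amount # minor units of item.currency
    }
    # Assumption: source.user is null for every other source type.
    if item.source.user != null
  ]
}
```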

<a id="nestedatt--items--source--organization"></a>
### Nested Schema for `items.source.organization`


<a id="nestedatt--items--source--organization_service"></a>
### Nested Schema for `items.source.organization_service`

Read-Only:

- `service` (String)


<a id="nestedatt--items--source--rbac_group"></a>
### Nested Schema for `items.source.rbac_group`

Read-Only:

- `rbac_group_id` (String)


<a id="nestedatt--items--source--seat_tier"></a>
### Nested Schema for `items.source.seat_tier`

Read-Only:

- `seat_tier` (String)


<a id="nestedatt--items--source--usage_tier"></a>
### Nested Schema for `items.source.usage_tier`


<a id="nestedatt--items--source--user"></a>
### Nested Schema for `items.source.user`

Read-Only:

- `user_id` (String) Tagged ID of the member the spend limit applies to.


<a id="nestedatt--items--source--workspace"></a>
### Nested Schema for `items.source.workspace`

Read-Only:

- `workspace_id` (String) Tagged ID of the workspace the spend limit applies to.
