---
# generated by https://github.com/hashicorp/terraform-plugin-docs
page_title: "anthropic_federation_issuer Data Source - Anthropic"
subcategory: ""
description: |-
  Retrieves a registered external OIDC identity provider (IdP).
  A federation issuer records an external IdP that the organization trusts for the RFC 7523
  jwt-bearer grant. The issuer_url must match the JWT iss claim exactly.
---

# anthropic_federation_issuer (Data Source)

Retrieves a registered external OIDC identity provider (IdP).

A federation issuer records an external IdP that the organization trusts for the RFC 7523
`jwt-bearer` grant. The `issuer_url` must match the JWT `iss` claim exactly.
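
## Example Usage

A minimal sketch of looking up an issuer and exposing the value that incoming JWTs must carry in `iss`. It assumes the Anthropic provider is already configured; the variable, the `example` label, and the output name are hypothetical.

```terraform
# Hypothetical input: the ID of an issuer that already exists.
variable "federation_issuer_id" {
  type        = string
  description = "ID of the federation issuer to look up."
}

# Assumes the provider is configured elsewhere in this module.
data "anthropic_federation_issuer" "example" {
  federation_issuer_id = var.federation_issuer_id
}

# Hypothetical output: the exact value required in the JWT `iss` claim.
output "expected_iss_claim" {
  value = data.anthropic_federation_issuer.example.issuer_url
}
```

Because the match is exact, a difference as small as a trailing slash between the token's `iss` and `issuer_url` counts as a mismatch.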



<!-- schema generated by tfplugindocs -->
## Schema

### Required

- `federation_issuer_id` (String) ID of the federation issuer.

### Read-Only

- `archived_at` (String) When this issuer was archived. If set, all rules referencing this issuer reject token exchange.
- `archived_by_actor_id` (String) Tagged ID (`user_`/`svac_`) of the actor that archived this issuer.
- `check_jti` (Boolean) Whether the `jwt-bearer` exchange enforces single use of the `jti` claim (replay protection) for tokens from this issuer. Applies only to assertions that carry a `jti` claim; tokens without one are accepted without single-use enforcement.
- `created_at` (String) When this issuer was created.
- `created_by_actor_id` (String) Tagged ID (`user_`/`svac_`) of the actor that created this issuer.
- `id` (String) ID of the federation issuer.
- `issuer_url` (String) The expected `iss` claim value. The `iss` claim of incoming JWTs must match it exactly.
- `jwks` (Attributes) How signing keys are obtained for signature verification. (see [below for nested schema](#nestedatt--jwks))
- `jwks_polling_disabled_at` (String) If set, Anthropic's JWKS poller has paused polling for this issuer after repeated fetch failures. Re-enable by sending `jwks_polling_disabled: false` via the issuer update endpoint (POST) once the upstream JWKS endpoint is fixed. An OAuth caller cannot send this when the issuer backs a rule with any scope other than `workspace:developer` or `workspace:inference`; use a Console session.
- `max_jwt_lifetime_seconds` (Number) Maximum allowed iat→exp spread for assertions from this issuer (1-176400 seconds, i.e. up to 49h). Assertions must carry both `iat` and `exp`; a missing `iat` is rejected.
- `name` (String) Admin-chosen slug identifier.
- `poll_status` (Attributes) Live state of Anthropic's JWKS polling for this issuer. Populated on both single-issuer retrieval and list responses, including archived issuers. Typically null for inline-key issuers (no polling), or when poll status is temporarily unavailable or polling has not started yet. (see [below for nested schema](#nestedatt--poll_status))
- `updated_at` (String) When this issuer was last updated.
- `updated_by_actor_id` (String) Tagged ID (`user_`/`svac_`) of the actor that last updated this issuer.
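
The read-only attributes above can be used to stop a plan when an issuer does not meet local policy. This is a sketch, assuming Terraform 1.2 or later (for `postcondition` blocks), that an unset `archived_at` is returned as `null`, and that `check_jti` and `max_jwt_lifetime_seconds` are populated. The variable, the `guarded` label, and the one-hour limit are hypothetical.

```terraform
# Hypothetical input: the ID of an issuer that already exists.
variable "federation_issuer_id" {
  type = string
}

data "anthropic_federation_issuer" "guarded" {
  federation_issuer_id = var.federation_issuer_id

  lifecycle {
    # Assumption: archived_at is null while the issuer is active.
    postcondition {
      condition     = self.archived_at == null
      error_message = "The issuer is archived, so its rules reject token exchange."
    }

    # Require replay protection for tokens that carry a jti claim.
    postcondition {
      condition     = self.check_jti
      error_message = "JTI single-use enforcement is disabled for this issuer."
    }

    # Hypothetical policy: allow at most one hour between iat and exp.
    postcondition {
      condition     = self.max_jwt_lifetime_seconds <= 3600
      error_message = "The allowed JWT lifetime exceeds one hour."
    }
  }
}
```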

<a id="nestedatt--jwks"></a>
### Nested Schema for `jwks`

Read-Only:

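- `discovery` (Attributes) Settings for obtaining keys through discovery. (see [below for nested schema](#nestedatt--jwks--discovery))
- `explicit_url` (Attributes) Settings for fetching keys from an explicit JWKS URL. (see [below for nested schema](#nestedatt--jwks--explicit_url))
- `inline` (Attributes) Keys stored inline with the issuer. (see [below for nested schema](#nestedatt--jwks--inline))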

<a id="nestedatt--jwks--discovery"></a>
### Nested Schema for `jwks.discovery`

Read-Only:

- `ca_cert_pem` (String) Optional custom CA (PEM) for TLS verification of the JWKS fetch.
- `discovery_base` (String) Set when the discovery URL differs from `issuer_url`.
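
To illustrate the fallback from `discovery_base` to `issuer_url`, the sketch below derives the discovery document URL, which can help when debugging key fetches. Anthropic fetches `<discovery_base or issuer_url>/.well-known/openid-configuration`, so the standard OpenID Connect Discovery path (`/.well-known/openid-configuration`) is appended to the base URL. The variable, local, and output names are hypothetical.

```terraform
# Hypothetical input: the ID of an issuer that already exists.
variable "federation_issuer_id" {
  type = string
}

data "anthropic_federation_issuer" "example" {
  federation_issuer_id = var.federation_issuer_id
}

locals {
  issuer = data.anthropic_federation_issuer.example

  # try() yields null if `discovery` is null; coalesce() then falls back to issuer_url.
  discovery_base = coalesce(
    try(local.issuer.jwks.discovery.discovery_base, null),
    local.issuer.issuer_url,
  )
}

# The standard OIDC well-known path is appended to the base.
# The result is only meaningful for issuers that use discovery.
output "discovery_document_url" {
  value = "${trimsuffix(local.discovery_base, "/")}/.well-known/openid-configuration"
}
```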


<a id="nestedatt--jwks--explicit_url"></a>
### Nested Schema for `jwks.explicit_url`

Read-Only:

- `ca_cert_pem` (String) Optional custom CA (PEM) for TLS verification of the JWKS fetch.
- `url` (String) URL of the JWKS endpoint.


<a id="nestedatt--jwks--inline"></a>
### Nested Schema for `jwks.inline`

Read-Only:

- `keys` (String) Inline JWK objects.



<a id="nestedatt--poll_status"></a>
### Nested Schema for `poll_status`

Read-Only:

- `consecutive_failures` (Number) Consecutive fetch failures since the last success.
- `last_fetched_at` (String) When the last successful fetch completed.
- `next_poll_at` (String) When the next fetch is scheduled. Null if polling is paused.
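
These fields, together with `jwks_polling_disabled_at`, can surface JWKS fetch problems during a plan. The sketch below assumes Terraform 1.5 or later (for `check` blocks) and that unset attributes are returned as `null`. The variable, the block names, and the threshold of three failures are hypothetical.

```terraform
# Hypothetical input: the ID of an issuer that already exists.
variable "federation_issuer_id" {
  type = string
}

data "anthropic_federation_issuer" "example" {
  federation_issuer_id = var.federation_issuer_id
}

locals {
  # poll_status can be null (e.g. inline keys), so a missing count is treated as 0.
  jwks_failures = coalesce(
    try(data.anthropic_federation_issuer.example.poll_status.consecutive_failures, null),
    0,
  )
}

check "jwks_polling_health" {
  # Hypothetical threshold: warn from the third consecutive failure onward.
  assert {
    condition     = local.jwks_failures < 3
    error_message = "JWKS fetch has failed ${local.jwks_failures} times in a row."
  }

  # Assumption: this attribute is null while polling is enabled.
  assert {
    condition     = data.anthropic_federation_issuer.example.jwks_polling_disabled_at == null
    error_message = "JWKS polling is paused for this issuer."
  }
}
```

A failed `check` assertion produces a warning rather than an error, so a temporary outage at the identity provider does not block unrelated changes.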
