---
# generated by https://github.com/hashicorp/terraform-plugin-docs
page_title: "anthropic_federation_issuers Data Source - Anthropic"
subcategory: ""
description: |-
  Lists federation issuers.
---

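# anthropic_federation_issuers (Data Source)

Lists federation issuers, including each issuer's signing-key configuration and JWKS polling status.
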
<!-- schema generated by tfplugindocs -->
## Schema

### Optional

- `include_archived` (Boolean) Whether to include archived issuers in the results. Defaults to `false`.
- `max_items` (Number) Maximum number of items to fetch. If unset or `0`, all items are fetched.
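
A minimal sketch of both optional arguments, assuming the Anthropic provider is already configured. The label `example` and the limit of 50 are illustrative choices.

```terraform
# Assumption: the provider is configured elsewhere; "example" is a hypothetical label.
data "anthropic_federation_issuers" "example" {
  include_archived = true # return archived issuers as well
  max_items        = 50   # illustrative cap; omit or set to 0 to fetch all items
}
```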

### Read-Only

- `items` (Attributes List) The federation issuers returned by the data source. (see [below for nested schema](#nestedatt--items))
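
Because `items` is a list, a `for` expression can reshape it into a lookup map. This sketch assumes each `id` is unique; the label `all` and the output name are hypothetical.

```terraform
# "all" is a hypothetical label; with no arguments, archived issuers are excluded.
data "anthropic_federation_issuers" "all" {}

# Hypothetical output: map each issuer ID to the `iss` value its JWTs must carry.
# Assumption: IDs are unique, since duplicate keys make the expression fail.
output "issuer_urls_by_id" {
  value = {
    for issuer in data.anthropic_federation_issuers.all.items :
    issuer.id => issuer.issuer_url
  }
}
```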

<a id="nestedatt--items"></a>
### Nested Schema for `items`

Read-Only:

- `archived_at` (String) When this issuer was archived. If set, all rules referencing this issuer reject token exchange.
- `archived_by_actor_id` (String) Tagged ID (`user_`/`svac_`) of the actor that archived this issuer.
- `check_jti` (Boolean) Whether the jwt-bearer exchange enforces JTI single-use (replay protection) for tokens from this issuer. Applies only to assertions carrying a `jti` claim; tokens without one are accepted without single-use enforcement.
- `created_at` (String) When this issuer was created.
- `created_by_actor_id` (String) Tagged ID (`user_`/`svac_`) of the actor that created this issuer.
- `id` (String) Tagged ID of the federation issuer.
- `issuer_url` (String) The expected `iss` claim value. The `iss` claim of incoming JWTs must match it exactly.
- `jwks` (Attributes) How signing keys are obtained for signature verification. (see [below for nested schema](#nestedatt--items--jwks))
- `jwks_polling_disabled_at` (String) If set, Anthropic's JWKS poller has paused polling for this issuer after repeated fetch failures. Re-enable by sending `jwks_polling_disabled: false` via the issuer update endpoint (POST) once the upstream JWKS endpoint is fixed. An OAuth caller cannot send this when the issuer backs a rule with any scope other than `workspace:developer` or `workspace:inference`; use a Console session.
- `max_jwt_lifetime_seconds` (Number) Maximum allowed iat→exp spread for assertions from this issuer (1-176400 seconds, i.e. up to 49h). Assertions must carry both `iat` and `exp`; a missing `iat` is rejected.
- `name` (String) Admin-chosen slug identifier.
- `poll_status` (Attributes) Live state of Anthropic's JWKS polling for this issuer. Populated on both single-issuer retrieval and list responses, including archived issuers. Typically null for inline-key issuers (no polling), or when poll status is temporarily unavailable or polling has not started yet. (see [below for nested schema](#nestedatt--items--poll_status))
- `updated_at` (String) When this issuer was last updated.
- `updated_by_actor_id` (String) Tagged ID (`user_`/`svac_`) of the actor that last updated this issuer.
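
These attributes can be combined into a simple audit of issuer settings. The sketch below assumes that unset timestamps are returned as `null`; the label `audit`, the output names, and the one-hour limit are hypothetical.

```terraform
# "audit" is a hypothetical label.
data "anthropic_federation_issuers" "audit" {
  include_archived = true
}

locals {
  issuers                = data.anthropic_federation_issuers.audit.items
  lifetime_limit_seconds = 3600 # hypothetical policy limit of one hour
}

# Archived issuers: rules that reference them reject token exchange.
# Assumption: archived_at is null when unset.
output "archived_issuers" {
  value = [for i in local.issuers : i.name if i.archived_at != null]
}

# Issuers with JTI single-use enforcement turned off.
output "issuers_without_jti_check" {
  value = [for i in local.issuers : i.name if i.check_jti == false]
}

# Issuers that allow an iat-to-exp interval longer than the policy limit.
output "long_lifetime_issuers" {
  value = [
    for i in local.issuers : i.name
    if coalesce(i.max_jwt_lifetime_seconds, 0) > local.lifetime_limit_seconds
  ]
}

# Issuers whose JWKS polling has been paused.
# Assumption: jwks_polling_disabled_at is null when unset.
output "paused_issuers" {
  value = [for i in local.issuers : i.name if i.jwks_polling_disabled_at != null]
}
```

Note that `check_jti = true` does not cover tokens that lack a `jti` claim, so an empty `issuers_without_jti_check` list does not by itself rule out replay.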

<a id="nestedatt--items--jwks"></a>
### Nested Schema for `items.jwks`

Read-Only:

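- `discovery` (Attributes) Settings for signing keys located through a discovery URL. (see [below for nested schema](#nestedatt--items--jwks--discovery))
- `explicit_url` (Attributes) Settings for signing keys fetched from an explicitly configured JWKS endpoint. (see [below for nested schema](#nestedatt--items--jwks--explicit_url))
- `inline` (Attributes) Signing keys supplied inline as JWK objects. (see [below for nested schema](#nestedatt--items--jwks--inline))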
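
One way to report which key source each issuer uses is to test the three attributes in turn. This sketch assumes at most one of them is non-null per issuer; the labels and returned strings are hypothetical.

```terraform
# "all" is a hypothetical label.
data "anthropic_federation_issuers" "all" {}

# Assumption: at most one of discovery, explicit_url, and inline is non-null.
# try() falls back to null if the jwks object itself is null.
output "jwks_source_by_id" {
  value = {
    for i in data.anthropic_federation_issuers.all.items :
    i.id => (
      try(i.jwks.discovery, null) != null ? "discovery" :
      try(i.jwks.explicit_url, null) != null ? "explicit_url" :
      try(i.jwks.inline, null) != null ? "inline" : "unknown"
    )
  }
}
```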

<a id="nestedatt--items--jwks--discovery"></a>
### Nested Schema for `items.jwks.discovery`

Read-Only:

- `ca_cert_pem` (String) Optional custom CA (PEM) for TLS verification of the JWKS fetch.
- `discovery_base` (String) Base URL used for discovery. Set when the discovery URL differs from `issuer_url`.
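
A sketch of resolving the effective discovery base, assuming discovery falls back to `issuer_url` when `discovery_base` is unset. The label and output name are hypothetical.

```terraform
# "all" is a hypothetical label.
data "anthropic_federation_issuers" "all" {}

# Assumption: issuer_url is the discovery base when discovery_base is unset.
# coalesce() returns the first argument that is neither null nor an empty string.
output "discovery_base_by_id" {
  value = {
    for i in data.anthropic_federation_issuers.all.items :
    i.id => coalesce(i.jwks.discovery.discovery_base, i.issuer_url)
    if try(i.jwks.discovery, null) != null
  }
}
```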


<a id="nestedatt--items--jwks--explicit_url"></a>
### Nested Schema for `items.jwks.explicit_url`

Read-Only:

- `ca_cert_pem` (String) Optional custom CA (PEM) for TLS verification of the JWKS fetch.
- `url` (String) URL of the JWKS endpoint.
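
To list explicit endpoints and flag those verified with a custom CA, something like the following may help. It assumes `ca_cert_pem` is `null` when unset; the label, output name, and `uses_custom_ca` key are hypothetical.

```terraform
# "all" is a hypothetical label.
data "anthropic_federation_issuers" "all" {}

# Include only issuers that use an explicit JWKS URL.
output "explicit_jwks_endpoints" {
  value = {
    for i in data.anthropic_federation_issuers.all.items :
    i.id => {
      url = i.jwks.explicit_url.url
      # Assumption: ca_cert_pem is null when no custom CA is configured.
      uses_custom_ca = i.jwks.explicit_url.ca_cert_pem != null
    } if try(i.jwks.explicit_url, null) != null
  }
}
```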


<a id="nestedatt--items--jwks--inline"></a>
### Nested Schema for `items.jwks.inline`

Read-Only:

- `keys` (String) Inline JWK objects.



<a id="nestedatt--items--poll_status"></a>
### Nested Schema for `items.poll_status`

Read-Only:

- `consecutive_failures` (Number) Number of consecutive JWKS fetch failures since the last successful fetch.
- `last_fetched_at` (String) When the last successful fetch completed.
- `next_poll_at` (String) When the next fetch is scheduled. Null if polling is paused.
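
Poll status can feed a `check` block (Terraform 1.5 or later) that warns when fetches keep failing. This is a sketch; the threshold of 3 and all labels are hypothetical and unrelated to the point at which Anthropic pauses polling.

```terraform
# "all" is a hypothetical label.
data "anthropic_federation_issuers" "all" {}

locals {
  failure_threshold = 3 # hypothetical alerting threshold

  # poll_status may be null (e.g. inline-key issuers); try() skips those issuers.
  failing_issuers = [
    for i in data.anthropic_federation_issuers.all.items : i.name
    if try(i.poll_status.consecutive_failures >= local.failure_threshold, false)
  ]
}

check "jwks_polling_healthy" {
  assert {
    condition     = length(local.failing_issuers) == 0
    error_message = "JWKS polling is failing for: ${join(", ", local.failing_issuers)}"
  }
}
```

A failed `check` assertion produces a warning rather than an error, so an upstream JWKS outage does not block a plan or apply.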
