---
# generated by https://github.com/hashicorp/terraform-plugin-docs
page_title: "anthropic_federation_rule Data Source - Anthropic"
subcategory: ""
description: |-
  Authorization rule binding an external OIDC identity to Anthropic.
  At token exchange, Anthropic evaluates the rule's match conditions and mints
  an OAuth access token for the resolved target. The token is scoped to a
  single workspace where the rule is enabled; if the rule is enabled for more
  than one, the caller chooses the workspace at exchange time. For rules
  enabled via workspace_ids or applies_to_all_workspaces, the target service
  account must be a member of that workspace (it is implicitly a member of
  the default workspace). Rules carrying only the legacy workspace_id binding
  do not enforce this membership check.
---

# anthropic_federation_rule (Data Source)

Authorization rule binding an external OIDC identity to Anthropic.

At token exchange, Anthropic evaluates the rule's match conditions and mints
an OAuth access token for the resolved target. The token is scoped to a
single workspace where the rule is enabled; if the rule is enabled for more
than one, the caller chooses the workspace at exchange time. For rules
enabled via `workspace_ids` or `applies_to_all_workspaces`, the target service
account must be a member of that workspace (it is implicitly a member of
the default workspace). Rules carrying only the legacy `workspace_id` binding
do not enforce this membership check.
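
## Example Usage

A minimal sketch that reads a rule by ID and checks whether it is enabled for a given workspace. The variables, locals, and output names are hypothetical.

```terraform
# Hypothetical inputs; supply real IDs from your organization.
variable "federation_rule_id" {
  type = string
}

variable "workspace_id" {
  type = string
}

data "anthropic_federation_rule" "example" {
  federation_rule_id = var.federation_rule_id
}

locals {
  rule = data.anthropic_federation_rule.example
}

# True if the rule applies to all workspaces or lists this one explicitly.
output "rule_enabled_for_workspace" {
  value = (
    local.rule.applies_to_all_workspaces == true ||
    contains(local.rule.workspace_ids, var.workspace_id)
  )
}
```

The check does not cover the legacy `workspace_id` binding or service account membership, since neither appears in this schema.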



<!-- schema generated by tfplugindocs -->
## Schema

### Optional

- `federation_rule_id` (String) ID of the federation rule.
- `find_one_by` (Attributes) Filters for looking up a single federation rule. (see [below for nested schema](#nestedatt--find_one_by))

### Read-Only

- `applies_to_all_workspaces` (Boolean) When true, this rule is enabled for every workspace in the organization (including ones created after the rule), and `workspace_ids` is ignored at exchange time.
- `archived_at` (String) If set, this rule is archived and rejects token exchange.
- `archived_by_actor_id` (String) Tagged ID (`user_`/`svac_`) of the actor that archived this rule.
- `created_at` (String) When this rule was created.
- `created_by_actor_id` (String) Tagged ID (`user_`/`svac_`) of the actor that created this rule.
- `description` (String) Optional free-text description.
- `id` (String) ID of the federation rule.
- `issuer_id` (String) Tagged ID of the issuer whose tokens this rule accepts.
- `issuer_name` (String) Issuer's display name at read time.
- `match` (Attributes) Conditions the verified JWT must satisfy for this rule to apply. All populated matcher fields must pass. (see [below for nested schema](#nestedatt--match))
- `name` (String) Admin-chosen slug identifier.
- `oauth_scope` (String) Space-separated OAuth scopes granted on the minted token.
- `target` (Attributes) What this rule targets. Check `type` before reading the other fields. Tokens minted via a rule whose target `type` is `service_account` act as that service account. (see [below for nested schema](#nestedatt--target))
- `token_lifetime_seconds` (Number) Lifetime in seconds of access tokens minted via this rule. The lifetime of a minted token is capped at `max(60, min(this value, 2 × remaining assertion validity))` seconds.
- `updated_at` (String) When this rule was last updated.
- `updated_by_actor_id` (String) Tagged ID (`user_`/`svac_`) of the actor that last updated this rule.
- `workspace_ids` (List of String) Tagged IDs of the workspaces this rule is enabled for. May be empty for older rules that only carry the legacy `workspace_id` binding. Ignored at exchange time when `applies_to_all_workspaces` is true (the list may still be non-empty).
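
The cap on `token_lifetime_seconds` means a nearly expired assertion yields a shorter-lived token. The sketch below evaluates the documented formula locally; the local names and sample values are hypothetical, and the remaining validity is assumed to be measured in seconds.

```terraform
locals {
  # Hypothetical sample values, all in seconds.
  token_lifetime_seconds = 3600
  remaining_validity     = [3000, 300, 20]

  # max(60, min(configured lifetime, 2 × remaining assertion validity))
  lifetime_caps = [
    for remaining in local.remaining_validity :
    max(60, min(local.token_lifetime_seconds, 2 * remaining))
  ]
}

output "lifetime_caps" {
  value = local.lifetime_caps # [3600, 600, 60]
}
```

The three results show each regime in turn: the configured lifetime applies, twice the remaining validity applies, and the 60-second floor applies.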

<a id="nestedatt--find_one_by"></a>
### Nested Schema for `find_one_by`

Optional:

- `include_archived` (Boolean) Include archived rules. Defaults to false.
- `issuer_id` (String) Filter to rules referencing this federation issuer.
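
When the rule ID is not known, these filters can be used instead. A minimal sketch, assuming the issuer is referenced by exactly one active rule and that `federation_rule_id` can be omitted when `find_one_by` is set; the variable and output names are hypothetical.

```terraform
# Hypothetical input: tagged ID of the federation issuer.
variable "issuer_id" {
  type = string
}

# Assumption: exactly one non-archived rule references this issuer.
data "anthropic_federation_rule" "by_issuer" {
  find_one_by = {
    issuer_id        = var.issuer_id
    include_archived = false # the default, shown for clarity
  }
}

output "federation_rule_id" {
  value = data.anthropic_federation_rule.by_issuer.id
}
```

`find_one_by` is a nested attribute rather than a block, so it is assigned with `=`.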


<a id="nestedatt--match"></a>
### Nested Schema for `match`

Read-Only:

- `audience` (String) Exact match against the `aud` claim (any element if array). When omitted, the JWT's `aud` must still equal Anthropic's expected audience for the issuer; setting this field overrides that default.
- `claims` (Map of String) Exact-match `{claim: value}` pairs against top-level claims. Only string-valued claims can be matched; use `condition` for non-string claims.
- `condition` (String) CEL expression over claims for logic the structural fields can't express. Must evaluate to a boolean and may reference only the `claims` variable; a constant-true expression (such as `true`) is rejected with HTTP 400.
- `subject_prefix` (String) Match the verified JWT `sub` claim. Exact match unless the value ends with `*`, in which case it is a prefix match. Example: `repo:my-org/my-repo:ref:refs/heads/main`.
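
The exact-versus-prefix behavior of `subject_prefix` can be illustrated locally. This sketch mirrors the description above and is not the server's implementation; the local names, the wildcard pattern, and the second subject are hypothetical, and `startswith` and `endswith` require Terraform 1.3 or later.

```terraform
locals {
  # Hypothetical pattern and sample `sub` claims.
  subject_prefix = "repo:my-org/my-repo:*"
  subjects = [
    "repo:my-org/my-repo:ref:refs/heads/main",
    "repo:my-org/other-repo:ref:refs/heads/main",
  ]

  # A trailing "*" switches from exact matching to prefix matching.
  is_prefix = endswith(local.subject_prefix, "*")

  subject_matches = [
    for sub in local.subjects : (
      local.is_prefix
      ? startswith(sub, trimsuffix(local.subject_prefix, "*"))
      : sub == local.subject_prefix
    )
  ]
}

output "subject_matches" {
  value = local.subject_matches # [true, false]
}
```

A matching subject is not sufficient on its own: every other populated `match` field must also pass.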


<a id="nestedatt--target"></a>
### Nested Schema for `target`

Read-Only:

- `service_account` (Attributes) Service account that tokens minted via this rule act as. (see [below for nested schema](#nestedatt--target--service_account))

<a id="nestedatt--target--service_account"></a>
### Nested Schema for `target.service_account`

Read-Only:

- `service_account_id` (String) Tagged ID of the service account to mint tokens for.
- `service_account_name` (String) Service account's display name at read time. Ignored on writes.
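
To see which identity a rule's tokens act as, read the nested target. A minimal sketch; the variable and output names are hypothetical.

```terraform
# Hypothetical input: ID of the rule to inspect.
variable "federation_rule_id" {
  type = string
}

data "anthropic_federation_rule" "example" {
  federation_rule_id = var.federation_rule_id
}

output "target_service_account_id" {
  value = data.anthropic_federation_rule.example.target.service_account.service_account_id
}
```

The ID is likely the safer value to reference elsewhere, since `service_account_name` only reflects the display name at read time.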
