---
# generated by https://github.com/hashicorp/terraform-plugin-docs
page_title: "anthropic_federation_rules Data Source - Anthropic"
subcategory: ""
description: |-
  Lists federation rules, optionally filtered by federation issuer.
---

# anthropic_federation_rules (Data Source)

Lists federation rules, optionally filtered by federation issuer.

<!-- schema generated by tfplugindocs -->
## Schema

### Optional

- `include_archived` (Boolean) Whether to include archived rules. Defaults to `false`.
- `issuer_id` (String) Return only the rules that reference this federation issuer.
- `max_items` (Number) Maximum number of items to fetch. If unset or 0, all items are fetched.
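
A minimal sketch of how these arguments might be combined, assuming the provider is already configured. The variable, the data source label `by_issuer`, the output name, and the limit of 50 are hypothetical.

```terraform
# Hypothetical input: the ID of the issuer to filter on.
variable "issuer_id" {
  type = string
}

data "anthropic_federation_rules" "by_issuer" {
  issuer_id        = var.issuer_id
  include_archived = true # defaults to false when omitted
  max_items        = 50   # illustrative limit; omit or set to 0 to fetch all
}

# Names of the rules that were returned.
output "rule_names" {
  value = [for rule in data.anthropic_federation_rules.by_issuer.items : rule.name]
}
```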

### Read-Only

- `items` (Attributes List) The federation rules returned by the data source. (see [below for nested schema](#nestedatt--items))

<a id="nestedatt--items"></a>
### Nested Schema for `items`

Read-Only:

- `applies_to_all_workspaces` (Boolean) When true, this rule is enabled for every workspace in the organization (including workspaces created after the rule), and `workspace_ids` is ignored at exchange time.
- `archived_at` (String) If set, this rule is archived and rejects token exchange.
- `archived_by_actor_id` (String) Tagged ID (`user_`/`svac_`) of the actor that archived this rule.
- `created_at` (String) When this rule was created.
- `created_by_actor_id` (String) Tagged ID (`user_`/`svac_`) of the actor that created this rule.
- `description` (String) Optional free-text description.
- `id` (String) Tagged ID of the federation rule.
- `issuer_id` (String) Tagged ID of the issuer whose tokens this rule accepts.
- `issuer_name` (String) Issuer's display name at read time.
- `match` (Attributes) Conditions the verified JWT must satisfy for this rule to apply. All populated matcher fields must pass. (see [below for nested schema](#nestedatt--items--match))
- `name` (String) Admin-chosen slug identifier.
- `oauth_scope` (String) Space-separated OAuth scopes granted on the minted token.
- `target` (Attributes) What this rule targets. Check `type` before reading the other fields. Tokens minted via a rule whose target `type` is `service_account` act as that service account. (see [below for nested schema](#nestedatt--items--target))
- `token_lifetime_seconds` (Number) Lifetime in seconds of access tokens minted via this rule. Minted tokens are capped at `max(60, min(this value, 2 × remaining assertion validity))` seconds.
- `updated_at` (String) When this rule was last updated.
- `updated_by_actor_id` (String) Tagged ID (`user_`/`svac_`) of the actor that last updated this rule.
- `workspace_ids` (List of String) Tagged IDs of the workspaces this rule is enabled for. May be empty for older rules that only carry the legacy `workspace_id` binding. Ignored at exchange time when `applies_to_all_workspaces` is true (the list may still be non-empty).
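
The `archived_at`, `applies_to_all_workspaces`, `workspace_ids`, and `token_lifetime_seconds` attributes can be read together to estimate which rules are usable in a workspace and how long their tokens may last. This is a sketch, not the server's logic: the variable, local, and output names are hypothetical, and it assumes that an unset `archived_at` reads as `null` and that `token_lifetime_seconds` is always populated.

```terraform
# Hypothetical input: the workspace to check.
variable "workspace_id" {
  type = string
}

# Hypothetical input: seconds of validity left on the assertion.
variable "remaining_assertion_seconds" {
  type = number
}

data "anthropic_federation_rules" "all" {
  include_archived = true
}

locals {
  # Keep unarchived rules (assumed: archived_at is null) that either apply
  # to every workspace or list this workspace explicitly.
  usable_rules = [
    for rule in data.anthropic_federation_rules.all.items : rule
    if rule.archived_at == null && (
      rule.applies_to_all_workspaces == true ||
      contains(rule.workspace_ids == null ? [] : rule.workspace_ids, var.workspace_id)
    )
  ]
}

# Apply the documented cap per rule (assumed: token_lifetime_seconds is set).
output "lifetime_cap_seconds" {
  value = {
    for rule in local.usable_rules :
    rule.id => max(60, min(rule.token_lifetime_seconds, 2 * var.remaining_assertion_seconds))
  }
}
```

For a rule with a lifetime of 3600 seconds, 300 seconds of remaining assertion validity gives a cap of 600 seconds, and 10 seconds of remaining validity falls back to the 60-second floor. Older rules that only carry the legacy `workspace_id` binding are not picked up by this filter, because their `workspace_ids` may be empty.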

<a id="nestedatt--items--match"></a>
### Nested Schema for `items.match`

Read-Only:

- `audience` (String) Exact match against the `aud` claim (against any element, if the claim is an array). When omitted, the JWT's `aud` must still equal Anthropic's expected audience for the issuer; setting this field overrides that default.
- `claims` (Map of String) Exact-match `{claim: value}` pairs against top-level claims. Only string-valued claims can be matched; use `condition` for non-string claims.
- `condition` (String) CEL expression over claims, for logic the structural fields can't express. Must evaluate to a boolean and may reference only the `claims` variable; a constant-true expression (such as `true`) is rejected with HTTP status 400.
- `subject_prefix` (String) Match the verified JWT `sub` claim. Exact match unless the value ends with `*`, in which case it is a prefix match. Example: `repo:my-org/my-repo:ref:refs/heads/main`.
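
The `subject_prefix` and `claims` checks can be approximated locally to see which rules a given set of claims might pass. This sketch assumes Terraform 1.3 or later (for `startswith` and `endswith`) and treats an unset `subject_prefix` or `claims` as passing. It does not evaluate `audience` or `condition`, so it is only a partial preview of the real check. The variable, local, and output names are hypothetical.

```terraform
# Hypothetical input: string-valued top-level claims of a JWT, including "sub".
variable "jwt_claims" {
  type = map(string)
}

data "anthropic_federation_rules" "candidates" {}

locals {
  subject = lookup(var.jwt_claims, "sub", "")

  # All populated matcher fields must pass. An unset subject_prefix is
  # normalized to "*" (empty prefix) and unset claims to an empty map.
  matchers = {
    for rule in data.anthropic_federation_rules.candidates.items : rule.id => {
      subject = coalesce(try(rule.match.subject_prefix, null), "*")
      claims  = try(rule.match.claims, null) == null ? {} : rule.match.claims
    }
  }
}

# IDs of rules whose subject_prefix and claims both pass.
output "candidate_rule_ids" {
  value = [
    for id, m in local.matchers : id
    if (
      # A trailing "*" means prefix match; anything else is an exact match.
      (endswith(m.subject, "*")
        ? startswith(local.subject, trimsuffix(m.subject, "*"))
        : local.subject == m.subject) &&
      # Every listed claim must be present with exactly the listed value.
      alltrue([for k, v in m.claims : try(var.jwt_claims[k], null) == v])
    )
  ]
}
```

Under these rules, a `subject_prefix` of `repo:my-org/my-repo:*` accepts the subject `repo:my-org/my-repo:ref:refs/heads/main`, while the same value without the trailing `*` does not.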


<a id="nestedatt--items--target"></a>
### Nested Schema for `items.target`

Read-Only:

- `service_account` (Attributes) The service account this rule mints tokens for. (see [below for nested schema](#nestedatt--items--target--service_account))

<a id="nestedatt--items--target--service_account"></a>
### Nested Schema for `items.target.service_account`

Read-Only:

- `service_account_id` (String) Tagged ID of the service account to mint tokens for.
- `service_account_name` (String) Service account's display name at read time. Ignored on writes.
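
One possible use of these attributes is to group rules by the service account they mint tokens for. The data source label and output name are hypothetical.

```terraform
data "anthropic_federation_rules" "targets" {}

# Map each service account ID to the names of the rules targeting it.
output "rules_by_service_account" {
  value = {
    for rule in data.anthropic_federation_rules.targets.items :
    # The trailing "..." groups values that share the same key into a list.
    rule.target.service_account.service_account_id => rule.name...
    # Skip any rule that has no service account ID.
    if try(rule.target.service_account.service_account_id, null) != null
  }
}
```

Keying on `service_account_id` is the safer choice here, since `service_account_name` is only the display name at read time.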
