---
# generated by https://github.com/hashicorp/terraform-plugin-docs
page_title: "anthropic_models Data Source - Anthropic"
subcategory: ""
description: |-
  
---

# anthropic_models (Data Source)





<!-- schema generated by tfplugindocs -->
## Schema

### Optional

- `max_items` (Number) Maximum number of items to fetch. If unset or 0, all items are fetched.
- `model_lifecycle` (List of String) Filters the list to models in any of the given lifecycle stages (`active`, `deprecated`, or `retired`). Accepts up to 3 values. When omitted, the list contains the `active` and `deprecated` models; `retired` models appear only when `retired` is requested explicitly. An empty list matches nothing.
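
A minimal sketch of these two arguments, assuming the `anthropic` provider is already configured. The block labels, output names, and the limit of 10 are illustrative.

```terraform
# No arguments: fetches every `active` and `deprecated` model.
# The label "default" is hypothetical.
data "anthropic_models" "default" {}

# `retired` models are returned only when requested explicitly.
# The label "retired" and the limit of 10 are hypothetical.
data "anthropic_models" "retired" {
  model_lifecycle = ["retired"]
  max_items       = 10
}

output "default_model_ids" {
  value = [for m in data.anthropic_models.default.items : m.id]
}

output "retired_model_ids" {
  value = [for m in data.anthropic_models.retired.items : m.id]
}
```

Omitting `model_lifecycle` and setting it to `[]` are not equivalent: the first applies the default filter, while the second returns no models.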

### Read-Only

- `items` (Attributes List) The models returned by the data source. (see [below for nested schema](#nestedatt--items))

<a id="nestedatt--items"></a>
### Nested Schema for `items`

Read-Only:

- `capabilities` (Attributes) Object mapping capability names to their support details. Keys are always present for all known capabilities. (see [below for nested schema](#nestedatt--items--capabilities))
- `created_at` (String) RFC 3339 datetime string representing the time at which the model was released. May be set to an epoch value if the release date is unknown.
- `deprecated_at` (String) RFC 3339 datetime string representing the time of the model's most recent deprecation. Populated for `deprecated` and `retired` models; `null` while the model is `active`.
- `display_name` (String) A human-readable name for the model.
- `id` (String) Unique model identifier.
- `line` (String) The model line this model belongs to, such as `opus` for both Claude Opus 4.5 and Claude Opus 4.6. More lines may be added. `null` when the model belongs to no line; do not infer a line from the `id`. Available values: `haiku`, `sonnet`, `opus`, `fable`, `mythos`.
- `max_input_tokens` (Number) Maximum input context window size in tokens for this model.
- `max_tokens` (Number) Maximum value for the `max_tokens` parameter when using this model.
- `model_lifecycle` (String) The model's current lifecycle stage. Available values: `active`, `deprecated`, `retired`.
  - `active`: The model is available for use, open to new adopters, and not scheduled for retirement.
  - `deprecated`: The model remains callable for organizations with existing access, but is headed for retirement and closed to new adopters.
  - `retired`: The model is no longer available for use; inference requests naming it fail. It remains in the catalogue as the historical record of its retirement.
- `retires_at` (String) RFC 3339 datetime string representing the model's currently scheduled retirement date. The schedule can be revised until retirement occurs; `null` while the model is `active` or while no retirement is scheduled. A past date on a `deprecated` model means retirement is overdue, not that it has occurred: `lifecycle` is the retirement signal.
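
Both `line` and `retires_at` can be `null`, so expressions that read them need to handle that case. One possible sketch groups models by line and lists deprecated models whose retirement date has passed. It assumes Terraform 1.5 or later (for `plantimestamp`); the block labels, output names, and the `"none"` placeholder are illustrative.

```terraform
# The label "catalogue" is hypothetical. Defaults to active + deprecated models.
data "anthropic_models" "catalogue" {}

locals {
  # Drop null dates first so that timecmp only ever receives a timestamp.
  scheduled_retirements = {
    for m in data.anthropic_models.catalogue.items : m.id => m.retires_at
    if m.model_lifecycle == "deprecated" && m.retires_at != null
  }
}

output "model_ids_by_line" {
  # "none" is a hypothetical key for models whose `line` is null.
  # The trailing "..." groups all ids that share a key into a list.
  value = {
    for m in data.anthropic_models.catalogue.items :
    coalesce(m.line, "none") => m.id...
  }
}

output "overdue_retirements" {
  # timecmp returns -1 when the first timestamp is earlier than the second.
  value = [
    for id, retires_at in local.scheduled_retirements : id
    if timecmp(retires_at, plantimestamp()) < 0
  ]
}
```

Models listed in `overdue_retirements` are still `deprecated`, not `retired`; the date alone does not indicate that retirement has happened.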

<a id="nestedatt--items--capabilities"></a>
### Nested Schema for `items.capabilities`

Read-Only:

- `async_tools` (Attributes) Whether the model accepts async tools: the `wait_20261101` tool, a `tool_result` whose `status` is `running`, and later results for the same tool call. When `supported` is false, a request that uses any of them gets a 400 from this model. (see [below for nested schema](#nestedatt--items--capabilities--async_tools))
- `batch` (Attributes) Whether the model supports the Batch API. (see [below for nested schema](#nestedatt--items--capabilities--batch))
- `citations` (Attributes) Whether the model supports citation generation. (see [below for nested schema](#nestedatt--items--capabilities--citations))
- `code_execution` (Attributes) Whether code that the model runs in the code execution tool can call the request's other tools, as in programmatic tool calling and dynamic filtering for web search and web fetch. Support for the code execution tool itself is in `server_tools.code_execution`. (see [below for nested schema](#nestedatt--items--capabilities--code_execution))
- `context_management` (Attributes) Context management support and available strategies. (see [below for nested schema](#nestedatt--items--capabilities--context_management))
- `effort` (Attributes) Effort (`reasoning_effort`) support and available levels. (see [below for nested schema](#nestedatt--items--capabilities--effort))
- `image_input` (Attributes) Whether the model accepts image content blocks. (see [below for nested schema](#nestedatt--items--capabilities--image_input))
- `pdf_input` (Attributes) Whether the model accepts PDF content blocks. (see [below for nested schema](#nestedatt--items--capabilities--pdf_input))
- `server_tools` (Attributes) Whether this model supports the web search and code execution server tools. `supported` is true when the model supports at least one of the tools. A supported tool can still be rejected for your organization, for example when an admin has turned web search off. (see [below for nested schema](#nestedatt--items--capabilities--server_tools))
- `structured_outputs` (Attributes) Whether the model supports structured outputs (JSON mode and strict tool schemas). (see [below for nested schema](#nestedatt--items--capabilities--structured_outputs))
- `thinking` (Attributes) Thinking capability and supported type configurations. (see [below for nested schema](#nestedatt--items--capabilities--thinking))
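
Each capability exposes a `supported` flag, which can be used to shortlist models. A minimal sketch that keeps active models accepting PDF input and supporting structured outputs; the block label, output name, and choice of capabilities are illustrative.

```terraform
# The label "active" is hypothetical.
data "anthropic_models" "active" {
  model_lifecycle = ["active"]
}

output "pdf_extraction_model_ids" {
  # try() is a defensive assumption: a null value is treated as unsupported
  # instead of failing the plan.
  value = [
    for m in data.anthropic_models.active.items : m.id
    if try(
      m.capabilities.pdf_input.supported && m.capabilities.structured_outputs.supported,
      false
    )
  ]
}
```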

<a id="nestedatt--items--capabilities--async_tools"></a>
### Nested Schema for `items.capabilities.async_tools`

Read-Only:

- `supported` (Boolean) Whether this capability is supported by the model.


<a id="nestedatt--items--capabilities--batch"></a>
### Nested Schema for `items.capabilities.batch`

Read-Only:

- `supported` (Boolean) Whether this capability is supported by the model.


<a id="nestedatt--items--capabilities--citations"></a>
### Nested Schema for `items.capabilities.citations`

Read-Only:

- `supported` (Boolean) Whether this capability is supported by the model.


<a id="nestedatt--items--capabilities--code_execution"></a>
### Nested Schema for `items.capabilities.code_execution`

Read-Only:

- `supported` (Boolean) Whether this capability is supported by the model.


<a id="nestedatt--items--capabilities--context_management"></a>
### Nested Schema for `items.capabilities.context_management`

Read-Only:

- `clear_thinking_20251015` (Attributes) Whether the `clear_thinking_20251015` strategy is supported. (see [below for nested schema](#nestedatt--items--capabilities--context_management--clear_thinking_20251015))
- `clear_tool_uses_20250919` (Attributes) Whether the `clear_tool_uses_20250919` strategy is supported. (see [below for nested schema](#nestedatt--items--capabilities--context_management--clear_tool_uses_20250919))
- `compact_20260112` (Attributes) Whether the `compact_20260112` strategy is supported. (see [below for nested schema](#nestedatt--items--capabilities--context_management--compact_20260112))
- `supported` (Boolean) Whether this capability is supported by the model.
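
The strategies sit next to a top-level `supported` boolean, so iterating over this object has to skip that key. A sketch that lists the supported strategies per model; the block label and output name are illustrative.

```terraform
# The label "context" is hypothetical.
data "anthropic_models" "context" {}

output "context_strategies_by_model" {
  value = {
    for m in data.anthropic_models.context.items : m.id => try([
      # Each strategy is an object with its own `supported` flag;
      # the top-level `supported` key is a plain boolean and is skipped.
      for name, strategy in m.capabilities.context_management : name
      if name != "supported" && try(strategy.supported, false)
    ], []) # Assumption: a null object yields an empty list.
  }
}
```

Iterating over the object avoids repeating the dated strategy names in configuration.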

<a id="nestedatt--items--capabilities--context_management--clear_thinking_20251015"></a>
### Nested Schema for `items.capabilities.context_management.clear_thinking_20251015`

Read-Only:

- `supported` (Boolean) Whether this capability is supported by the model.


<a id="nestedatt--items--capabilities--context_management--clear_tool_uses_20250919"></a>
### Nested Schema for `items.capabilities.context_management.clear_tool_uses_20250919`

Read-Only:

- `supported` (Boolean) Whether this capability is supported by the model.


<a id="nestedatt--items--capabilities--context_management--compact_20260112"></a>
### Nested Schema for `items.capabilities.context_management.compact_20260112`

Read-Only:

- `supported` (Boolean) Whether this capability is supported by the model.



<a id="nestedatt--items--capabilities--effort"></a>
### Nested Schema for `items.capabilities.effort`

Read-Only:

- `high` (Attributes) Whether the model supports the `high` effort level. (see [below for nested schema](#nestedatt--items--capabilities--effort--high))
- `low` (Attributes) Whether the model supports the `low` effort level. (see [below for nested schema](#nestedatt--items--capabilities--effort--low))
- `max` (Attributes) Whether the model supports the `max` effort level. (see [below for nested schema](#nestedatt--items--capabilities--effort--max))
- `medium` (Attributes) Whether the model supports the `medium` effort level. (see [below for nested schema](#nestedatt--items--capabilities--effort--medium))
- `supported` (Boolean) Whether this capability is supported by the model.
- `xhigh` (Attributes) Whether the model supports the `xhigh` effort level. (see [below for nested schema](#nestedatt--items--capabilities--effort--xhigh))
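
The levels are listed alphabetically here, not by rank. A sketch that reports the supported levels per model in ascending order; the ordering `low` to `max` is an assumption not stated on this page, and the block label and names are illustrative.

```terraform
# The label "effort" is hypothetical.
data "anthropic_models" "effort" {}

locals {
  # Assumption: ascending order of effort.
  effort_order = ["low", "medium", "high", "xhigh", "max"]
}

output "effort_levels_by_model" {
  value = {
    for m in data.anthropic_models.effort.items : m.id => [
      # try() treats a null level object as unsupported.
      for level in local.effort_order : level
      if try(m.capabilities.effort[level].supported, false)
    ]
  }
}
```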

<a id="nestedatt--items--capabilities--effort--high"></a>
### Nested Schema for `items.capabilities.effort.high`

Read-Only:

- `supported` (Boolean) Whether this capability is supported by the model.


<a id="nestedatt--items--capabilities--effort--low"></a>
### Nested Schema for `items.capabilities.effort.low`

Read-Only:

- `supported` (Boolean) Whether this capability is supported by the model.


<a id="nestedatt--items--capabilities--effort--max"></a>
### Nested Schema for `items.capabilities.effort.max`

Read-Only:

- `supported` (Boolean) Whether this capability is supported by the model.


<a id="nestedatt--items--capabilities--effort--medium"></a>
### Nested Schema for `items.capabilities.effort.medium`

Read-Only:

- `supported` (Boolean) Whether this capability is supported by the model.


<a id="nestedatt--items--capabilities--effort--xhigh"></a>
### Nested Schema for `items.capabilities.effort.xhigh`

Read-Only:

- `supported` (Boolean) Whether this capability is supported by the model.



<a id="nestedatt--items--capabilities--image_input"></a>
### Nested Schema for `items.capabilities.image_input`

Read-Only:

- `supported` (Boolean) Whether this capability is supported by the model.


<a id="nestedatt--items--capabilities--pdf_input"></a>
### Nested Schema for `items.capabilities.pdf_input`

Read-Only:

- `supported` (Boolean) Whether this capability is supported by the model.


<a id="nestedatt--items--capabilities--server_tools"></a>
### Nested Schema for `items.capabilities.server_tools`

Read-Only:

- `code_execution` (Attributes) Whether the model supports the code execution tool: true when the model supports at least one version of the tool, not necessarily every version. (see [below for nested schema](#nestedatt--items--capabilities--server_tools--code_execution))
- `supported` (Boolean) Whether this capability is supported by the model.
- `web_search` (Attributes) Whether the model supports the web search tool: true when the model supports at least one version of the tool, not necessarily every version. (see [below for nested schema](#nestedatt--items--capabilities--server_tools--web_search))
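
`server_tools.code_execution` and the top-level `code_execution` capability share a name but answer different questions. A sketch that shows them side by side; the block label, output name, and output keys are illustrative.

```terraform
# The label "tools" is hypothetical.
data "anthropic_models" "tools" {}

output "tool_support_by_model" {
  # The keys below are hypothetical; try() treats a null object as unsupported.
  value = {
    for m in data.anthropic_models.tools.items : m.id => {
      # The model supports at least one version of the web search tool.
      web_search = try(m.capabilities.server_tools.web_search.supported, false)
      # The model supports at least one version of the code execution tool.
      code_execution_tool = try(m.capabilities.server_tools.code_execution.supported, false)
      # Code run in that tool can call the request's other tools.
      code_can_call_tools = try(m.capabilities.code_execution.supported, false)
    }
  }
}
```

These flags describe the model only; a supported tool can still be rejected for your organization.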

<a id="nestedatt--items--capabilities--server_tools--code_execution"></a>
### Nested Schema for `items.capabilities.server_tools.code_execution`

Read-Only:

- `supported` (Boolean) Whether this capability is supported by the model.


<a id="nestedatt--items--capabilities--server_tools--web_search"></a>
### Nested Schema for `items.capabilities.server_tools.web_search`

Read-Only:

- `supported` (Boolean) Whether this capability is supported by the model.



<a id="nestedatt--items--capabilities--structured_outputs"></a>
### Nested Schema for `items.capabilities.structured_outputs`

Read-Only:

- `supported` (Boolean) Whether this capability is supported by the model.


<a id="nestedatt--items--capabilities--thinking"></a>
### Nested Schema for `items.capabilities.thinking`

Read-Only:

- `supported` (Boolean) Whether this capability is supported by the model.
- `types` (Attributes) Supported thinking type configurations. (see [below for nested schema](#nestedatt--items--capabilities--thinking--types))

<a id="nestedatt--items--capabilities--thinking--types"></a>
### Nested Schema for `items.capabilities.thinking.types`

Read-Only:

- `adaptive` (Attributes) Whether the model accepts thinking with type `adaptive` (the model decides whether and how much to think). (see [below for nested schema](#nestedatt--items--capabilities--thinking--types--adaptive))
- `between_tools` (Attributes) Whether the model accepts thinking with type `between_tools` (thinking is turned off, and any short progress updates the model writes between tool calls are returned as thinking blocks). False exactly when a request that sends this type gets a 400 from this model. A request that sends `between_tools` can still be rejected for another reason, such as an effort level the model does not allow with thinking off. (see [below for nested schema](#nestedatt--items--capabilities--thinking--types--between_tools))
- `disabled` (Attributes) Whether the model accepts thinking with type `disabled` (thinking is turned off). False exactly when a request that sends this type gets a 400 from this model. True on a model that does not support thinking. A request that sends `disabled` can still be rejected for another reason, such as an effort level the model does not allow with thinking off. (see [below for nested schema](#nestedatt--items--capabilities--thinking--types--disabled))
- `enabled` (Attributes) Whether the model accepts thinking with type `enabled` (extended thinking with a caller-set `budget_tokens`). (see [below for nested schema](#nestedatt--items--capabilities--thinking--types--enabled))
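
These flags can catch an unsupported thinking type before any request is sent. A minimal sketch using an output precondition, assuming Terraform 1.2 or later; the variables, block label, and output name are illustrative.

```terraform
# Hypothetical inputs: the model and thinking type your application will use.
variable "model_id" {
  type = string
}

variable "thinking_type" {
  type    = string
  default = "adaptive"
}

# The label "thinking" is hypothetical.
data "anthropic_models" "thinking" {}

locals {
  # one() returns the single match, or null when no model has this id.
  selected_model = one([
    for m in data.anthropic_models.thinking.items : m if m.id == var.model_id
  ])
}

output "checked_model_id" {
  value = var.model_id

  precondition {
    # Fails for an unknown model, an unknown type, or an unsupported type.
    condition     = try(local.selected_model.capabilities.thinking.types[var.thinking_type].supported, false)
    error_message = "The selected model was not found or does not accept the selected thinking type."
  }
}
```

Passing this check does not guarantee that a request succeeds, since it can still be rejected for another reason, such as an effort level the model does not allow with thinking off.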

<a id="nestedatt--items--capabilities--thinking--types--adaptive"></a>
### Nested Schema for `items.capabilities.thinking.types.adaptive`

Read-Only:

- `supported` (Boolean) Whether this capability is supported by the model.


<a id="nestedatt--items--capabilities--thinking--types--between_tools"></a>
### Nested Schema for `items.capabilities.thinking.types.between_tools`

Read-Only:

- `supported` (Boolean) Whether this capability is supported by the model.


<a id="nestedatt--items--capabilities--thinking--types--disabled"></a>
### Nested Schema for `items.capabilities.thinking.types.disabled`

Read-Only:

- `supported` (Boolean) Whether this capability is supported by the model.


<a id="nestedatt--items--capabilities--thinking--types--enabled"></a>
### Nested Schema for `items.capabilities.thinking.types.enabled`

Read-Only:

- `supported` (Boolean) Whether this capability is supported by the model.
