---
# generated by https://github.com/hashicorp/terraform-plugin-docs
page_title: "anthropic_organization Data Source - Anthropic"
subcategory: ""
description: |-
  Exposes the ID and name of the Organization as read-only attributes.
---

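# anthropic_organization (Data Source)

Exposes the ID and name of the Organization as read-only attributes. The schema defines no arguments.
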
<!-- schema generated by tfplugindocs -->
## Schema

### Read-Only

- `id` (String) ID of the Organization.
- `name` (String) Name of the Organization.
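
## Example Usage

A minimal sketch of reading the `id` and `name` attributes and exposing them as outputs. It assumes the `anthropic` provider is already declared and configured elsewhere in the module. The label `current` and the output names are hypothetical.

```terraform
# The anthropic provider is declared in required_providers and
# configured elsewhere.
# The schema lists only read-only attributes, so the block body is empty.
# "current" is a hypothetical label; any valid identifier works.
data "anthropic_organization" "current" {}

# Hypothetical output name; exposes the read-only `id` attribute.
output "organization_id" {
  description = "ID of the Organization."
  value       = data.anthropic_organization.current.id
}

# Hypothetical output name; exposes the read-only `name` attribute.
output "organization_name" {
  description = "Name of the Organization."
  value       = data.anthropic_organization.current.name
}
```

After `terraform apply`, a value can be read back with `terraform output -raw organization_id`. Referencing `data.anthropic_organization.current.id` in other blocks avoids hard-coding the ID in the configuration.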
