---
# generated by https://github.com/hashicorp/terraform-plugin-docs
page_title: "anthropic_organization_user Data Source - Anthropic"
subcategory: ""
description: |-
  Reads information about a single User in an Anthropic Organization.
---

# anthropic_organization_user (Data Source)

Reads information about a single User in an Anthropic Organization.

<!-- schema generated by tfplugindocs -->
## Schema

### Optional

- `find_one_by` (Attributes) Filters used to find a single User (see [below for nested schema](#nestedatt--find_one_by)).
- `user_id` (String) ID of the User to look up.
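
A minimal sketch of a lookup by ID, assuming the Anthropic provider is already installed and configured. The variable `lookup_user_id`, the label `by_id`, and the output `user_email` are hypothetical names chosen for illustration.

```terraform
# Assumption: the Anthropic provider is configured elsewhere in this module.

# Hypothetical input variable holding the ID of an existing User.
variable "lookup_user_id" {
  type        = string
  description = "ID of the User to look up."
}

# Read the User whose ID matches the variable ("by_id" is a hypothetical label).
data "anthropic_organization_user" "by_id" {
  user_id = var.lookup_user_id
}

# Hypothetical output exposing the User's email address.
output "user_email" {
  value = data.anthropic_organization_user.by_id.email
}
```

The schema marks both `user_id` and `find_one_by` as optional without stating how they interact, so this sketch sets only `user_id`.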

### Read-Only

- `added_at` (String) RFC 3339 datetime string indicating when the User joined the Organization.
- `email` (String) Email of the User.
- `id` (String) ID of the User.
- `name` (String) Name of the User.
- `role` (String) Organization role of the User.
  Available values: `admin`, `billing`, `claude_code_user`, `developer`, `managed`, `membership_admin`, `owner`, `primary_owner`, `user`.
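
The read-only attributes can be referenced in expressions once the data source has been read. This is a sketch assuming the Anthropic provider is already configured; the names `member_id`, `member`, `privileged_roles`, and `member_summary` are hypothetical, and the set of roles treated as privileged is an illustrative assumption rather than something the provider defines.

```terraform
# Assumption: the Anthropic provider is configured elsewhere in this module.

# Hypothetical input variable holding the ID of an existing User.
variable "member_id" {
  type = string
}

# Read the User ("member" is a hypothetical label).
data "anthropic_organization_user" "member" {
  user_id = var.member_id
}

locals {
  # Assumption: which roles count as privileged is an illustrative choice.
  privileged_roles = ["admin", "owner", "primary_owner"]
}

# Hypothetical output built from the read-only attributes.
output "member_summary" {
  value = {
    id   = data.anthropic_organization_user.member.id
    name = data.anthropic_organization_user.member.name
    role = data.anthropic_organization_user.member.role

    # Keep only the calendar date from the RFC 3339 timestamp.
    joined_on = formatdate("YYYY-MM-DD", data.anthropic_organization_user.member.added_at)

    # True when the User's role appears in the local list.
    is_privileged = contains(local.privileged_roles, data.anthropic_organization_user.member.role)
  }
}
```

Because `added_at` is an RFC 3339 string, it can be passed directly to Terraform's built-in `formatdate` function.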

<a id="nestedatt--find_one_by"></a>
### Nested Schema for `find_one_by`

Optional:

- `email` (String) Filter by user email.
- `roles` (List of String) Filter to Users whose `role` equals any one of the supplied values (multiple values are combined with OR). An empty list matches nothing.

  Accepted values depend on the organization type:
  - Console and API organizations accept `user`, `developer`, `billing`, `admin`, and `claude_code_user`.
  - Claude Enterprise organizations accept `user`, `owner`, `primary_owner`, `membership_admin`, and `managed`.
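
A minimal sketch of both filters, assuming the Anthropic provider is already configured for a Console or API organization. The address `user@example.com` is a placeholder, and the names `lookup_roles`, `by_email`, and `by_role` are hypothetical.

```terraform
# Assumption: the provider is configured for a Console or API organization.

# Find a User by email ("by_email" is a hypothetical label).
data "anthropic_organization_user" "by_email" {
  # find_one_by is a nested attribute, so it is assigned with "=".
  find_one_by = {
    email = "user@example.com" # Placeholder address.
  }
}

# Hypothetical variable listing the roles to match.
variable "lookup_roles" {
  type    = list(string)
  default = ["admin", "billing"]

  # Reject an empty list early, since it would match nothing.
  validation {
    condition     = length(var.lookup_roles) > 0
    error_message = "At least one role is required."
  }
}

# With the default value, match a User whose role is "admin" or "billing"
# ("by_role" is a hypothetical label).
data "anthropic_organization_user" "by_role" {
  find_one_by = {
    roles = var.lookup_roles
  }
}
```

The schema does not state what happens when several Users match, so a role-only filter is best reserved for roles known to be held by a single User.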
