---
# generated by https://github.com/hashicorp/terraform-plugin-docs
page_title: "anthropic_organization_users Data Source - Anthropic"
subcategory: ""
description: |-
  Lists the users in an Organization, optionally filtered by email or role.
---

# anthropic_organization_users (Data Source)

Lists the users in an Organization, optionally filtered by email or role.

<!-- schema generated by tfplugindocs -->
## Schema

### Optional

- `email` (String) Filter by user email.
- `max_items` (Number) Maximum number of items to fetch. If unset or 0, all items are fetched.
- `roles` (List of String) Filter to items whose `role` equals any one of the supplied values (multiple values are OR'ed together). An empty list matches nothing. Accepted values depend on the organization type:
  - Console and API organizations accept `user`, `developer`, `billing`, `admin`, and `claude_code_user`.
  - Claude Enterprise organizations accept `user`, `owner`, `primary_owner`, `membership_admin`, and `managed`.
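
A minimal sketch of the `roles` and `max_items` arguments, assuming the `anthropic` provider is already configured for a Console or API organization. The labels `privileged` and `filtered`, the variable `role_filter`, and the limit of 50 are hypothetical. The second data source also assumes that leaving `roles` unset applies no role filter.

```terraform
# Hypothetical label. Matches users whose role is "admin" OR "billing",
# fetching at most 50 items (an arbitrary limit).
data "anthropic_organization_users" "privileged" {
  roles     = ["admin", "billing"]
  max_items = 50
}

# Hypothetical input variable; an empty list is meant as "do not filter".
variable "role_filter" {
  type    = list(string)
  default = []
}

data "anthropic_organization_users" "filtered" {
  # An empty list matches nothing, so pass null to leave the argument unset.
  # Assumption: an unset `roles` applies no role filter.
  roles = length(var.role_filter) > 0 ? var.role_filter : null
}
```

Terraform treats an argument set to `null` as omitted, so the conditional keeps an empty `role_filter` from producing an empty result.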

### Read-Only

- `items` (Attributes List) The users returned by the data source. (see [below for nested schema](#nestedatt--items))
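
Because `items` is a list, a lookup by `email` still has to be reduced to a single value. One possible sketch, assuming the provider is already configured and that an email address matches at most one user; the label `by_email`, the output name `user_id`, and the address are hypothetical.

```terraform
# Hypothetical label and placeholder address.
data "anthropic_organization_users" "by_email" {
  email = "user@example.com"
}

# Hypothetical output name.
# Assumption: the email filter matches at most one user.
output "user_id" {
  # The splat collects every id; one() returns the single element,
  # or null when the list is empty.
  value = one(data.anthropic_organization_users.by_email.items[*].id)
}
```

Terraform's `one` function raises an error if the list holds more than one element, whereas `items[0]` would silently take the first match and would fail on an empty list.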

<a id="nestedatt--items"></a>
### Nested Schema for `items`

Read-Only:

- `added_at` (String) RFC 3339 datetime string indicating when the User joined the Organization.
- `email` (String) Email of the User.
- `id` (String) ID of the User.
- `name` (String) Name of the User.
- `role` (String) Organization role of the User. Available values: `admin`, `billing`, `claude_code_user`, `developer`, `managed`, `membership_admin`, `owner`, `primary_owner`, `user`.
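
The nested attributes can be reshaped with `for` expressions. A minimal sketch, assuming the provider is already configured and that `id` is unique per user; the label `all` and both output names are hypothetical.

```terraform
# Hypothetical label. No filters and no max_items, so all items are fetched.
data "anthropic_organization_users" "all" {}

# Hypothetical output: a map from each role to the emails holding that role.
output "emails_by_role" {
  value = {
    # The trailing "..." groups values that share the same key.
    for u in data.anthropic_organization_users.all.items : u.role => u.email...
  }
}

# Hypothetical output: a map from user ID to name and join date.
# Assumption: id is unique, so it is safe to use as a map key.
output "users_by_id" {
  value = {
    for u in data.anthropic_organization_users.all.items : u.id => {
      name = u.name
      # formatdate parses the RFC 3339 string and keeps only the date part.
      joined_on = formatdate("YYYY-MM-DD", u.added_at)
    }
  }
}
```

Keying by `id` rather than by list position keeps references stable if the order of `items` changes between reads.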
