---
# generated by https://github.com/hashicorp/terraform-plugin-docs
page_title: "anthropic_rate_limits Data Source - Anthropic"
subcategory: ""
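description: |-
  Lists the rate-limit entries that apply to your organization, optionally filtered by group type or model.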
---

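# anthropic_rate_limits (Data Source)

Lists the rate-limit entries that apply to your organization, optionally filtered by group type or model.
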
<!-- schema generated by tfplugindocs -->
## Schema

### Optional

- `group_type` (String) Filter by group type. Available values: `batch`, `files`, `model_group`, `skills`, `token_count`, `web_search`.
- `max_items` (Number) Maximum number of items to fetch. If unset or 0, all items are fetched.
- `model` (String) Filter to the single entry containing this model. Accepts full model names and aliases. Returns a 404 error if the model is not found or has no rate limits for this organization.
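
A minimal sketch of the optional arguments, assuming the `anthropic` provider is already configured for your organization. The block labels (`model_groups`, `for_model`), the `model` variable, and the cap of 10 items are hypothetical.

```terraform
# Assumption: the anthropic provider is configured elsewhere in this module.

# Hypothetical input: a full model name or an alias.
variable "model" {
  type = string
}

# Fetch at most 10 entries whose group type is "model_group".
data "anthropic_rate_limits" "model_groups" {
  group_type = "model_group"
  max_items  = 10 # Omit or set to 0 to fetch all items.
}

# Fetch only the entry that contains the given model.
data "anthropic_rate_limits" "for_model" {
  model = var.model
}
```

Because an unknown model produces a 404 error, the second read is likely to fail rather than return an empty list.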

### Read-Only

- `items` (Attributes List) The rate-limit entries returned by the data source. (see [below for nested schema](#nestedatt--items))
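
`items` is a list even when the `model` filter matches a single entry. One way to unwrap it is Terraform's built-in `one` function (Terraform 0.15 or later). This sketch assumes a configured provider; the names `lookup_model`, `single`, and `rate_limit_entry_id` are hypothetical.

```terraform
# Assumption: the anthropic provider is configured elsewhere in this module.

# Hypothetical input: a full model name or an alias.
variable "lookup_model" {
  type = string
}

data "anthropic_rate_limits" "single" {
  model = var.lookup_model
}

output "rate_limit_entry_id" {
  # one() returns the only element, null for an empty list,
  # and an error if the list has more than one element.
  value = one(data.anthropic_rate_limits.single.items[*].id)
}
```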

<a id="nestedatt--items"></a>
### Nested Schema for `items`

Read-Only:

- `group` (Attributes) The rate-limit group this entry's limits apply to. (see [below for nested schema](#nestedatt--items--group))
- `id` (String) Identifier of this rate-limit entry. It is stable within the organization and differs between organizations; the group's own identifier is `group.id`. Pass it as `rate_limit_id` to set a workspace's overrides for this group.
- `limits` (Attributes List) The limiter values that apply to this group. (see [below for nested schema](#nestedatt--items--limits))
- `models` (List of String) Model names this entry's limits apply to, including aliases. `null` when `group.type` is not `"model_group"`. The list covers the models your organization has access to, so it can differ between organizations.
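
Since `models` is `null` for entries that are not model groups, expressions that iterate over it need a null check. The sketch below builds a map from model name to entry `id`, assuming a configured provider and that each model appears in only one entry. The names `all` and `rate_limit_id_by_model` are hypothetical.

```terraform
# Assumption: the anthropic provider is configured elsewhere in this module.
data "anthropic_rate_limits" "all" {}

locals {
  # Build one { model => entry id } object per model-group entry, then merge them.
  # Assumption: a model belongs to a single entry, so keys do not collide.
  rate_limit_id_by_model = merge([
    for item in data.anthropic_rate_limits.all.items : {
      for model in distinct(item.models) : model => item.id
    } if item.models != null # Skip entries that are not model groups.
  ]...)
}

output "rate_limit_id_by_model" {
  value = local.rate_limit_id_by_model
}
```

Looking up the entry `id` this way avoids hard-coding a value that differs between organizations.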

<a id="nestedatt--items--group"></a>
### Nested Schema for `items.group`

Read-Only:

- `batch` (Attributes) The `batch` group type: the Message Batches API. (see [below for nested schema](#nestedatt--items--group--batch))
- `files` (Attributes) The `files` group type: the Files API. (see [below for nested schema](#nestedatt--items--group--files))
- `model_group` (Attributes) The `model_group` group type: a family of models. (see [below for nested schema](#nestedatt--items--group--model_group))
- `skills` (Attributes) The `skills` group type: the Skills API. (see [below for nested schema](#nestedatt--items--group--skills))
- `token_count` (Attributes) The `token_count` group type: the Token Count API. (see [below for nested schema](#nestedatt--items--group--token_count))
- `web_search` (Attributes) The `web_search` group type: the Messages API web search tool. (see [below for nested schema](#nestedatt--items--group--web_search))

<a id="nestedatt--items--group--batch"></a>
### Nested Schema for `items.group.batch`

Read-Only:

- `id` (String) Opaque identifier of the rate-limit group (for example, `rlg_01VPTCmyiu5ZLsWkcxYG2pY8`). It is the same in every organization and never changes, unlike the entry's own identifier, which differs per organization.


<a id="nestedatt--items--group--files"></a>
### Nested Schema for `items.group.files`

Read-Only:

- `id` (String) Opaque identifier of the rate-limit group (for example, `rlg_01VPTCmyiu5ZLsWkcxYG2pY8`). It is the same in every organization and never changes, unlike the entry's own identifier, which differs per organization.


<a id="nestedatt--items--group--model_group"></a>
### Nested Schema for `items.group.model_group`

Read-Only:

- `display_name` (String) Human-readable name of the model group (for example, `Claude Sonnet 4.x`). For display only; it may change.
- `id` (String) Opaque identifier of the rate-limit group (for example, `rlg_01VPTCmyiu5ZLsWkcxYG2pY8`). It is the same in every organization and never changes, unlike the entry's own identifier, which differs per organization.
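
Because `display_name` may change while the group `id` does not, matching on `id` is the safer choice. This sketch resolves a group `id` to the organization-specific entry `id`, assuming a configured provider and at most one entry per group. The names `model_group_id`, `families`, and `entry_id_for_group` are hypothetical.

```terraform
# Assumption: the anthropic provider is configured elsewhere in this module.

# Hypothetical input: a group identifier, which is the same in every organization.
variable "model_group_id" {
  type = string
}

data "anthropic_rate_limits" "families" {
  group_type = "model_group"
}

output "entry_id_for_group" {
  # Match on the stable group id, not on display_name.
  # Assumption: at most one entry per group; the value is null if none matches.
  value = one([
    for item in data.anthropic_rate_limits.families.items : item.id
    if item.group.model_group.id == var.model_group_id
  ])
}
```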


<a id="nestedatt--items--group--skills"></a>
### Nested Schema for `items.group.skills`

Read-Only:

- `id` (String) Opaque identifier of the rate-limit group (for example, `rlg_01VPTCmyiu5ZLsWkcxYG2pY8`). It is the same in every organization and never changes, unlike the entry's own identifier, which differs per organization.


<a id="nestedatt--items--group--token_count"></a>
### Nested Schema for `items.group.token_count`

Read-Only:

- `id` (String) Opaque identifier of the rate-limit group (for example, `rlg_01VPTCmyiu5ZLsWkcxYG2pY8`). It is the same in every organization and never changes, unlike the entry's own identifier, which differs per organization.


<a id="nestedatt--items--group--web_search"></a>
### Nested Schema for `items.group.web_search`

Read-Only:

- `id` (String) Opaque identifier of the rate-limit group (for example, `rlg_01VPTCmyiu5ZLsWkcxYG2pY8`). It is the same in every organization and never changes, unlike the entry's own identifier, which differs per organization.



<a id="nestedatt--items--limits"></a>
### Nested Schema for `items.limits`

Read-Only:

- `type` (String) The limiter type (for example, `requests_per_minute` or `input_tokens_per_minute_cache_aware`).
- `value` (Number) The configured limit value for this limiter type.
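
`limits` is a list of `type` and `value` pairs, which can be easier to use when keyed by `type`. A minimal sketch, assuming a configured provider and that each limiter type appears at most once per entry; the names `limits`, `limits_by_entry_id`, and the output name are hypothetical.

```terraform
# Assumption: the anthropic provider is configured elsewhere in this module.
data "anthropic_rate_limits" "limits" {}

locals {
  # { entry id => { limiter type => value } }
  # Assumption: limiter types are unique within an entry.
  limits_by_entry_id = {
    for item in data.anthropic_rate_limits.limits.items : item.id => {
      for limit in item.limits : limit.type => limit.value
    }
  }
}

output "requests_per_minute_by_entry_id" {
  # Include only entries that define a requests_per_minute limiter.
  value = {
    for id, limits in local.limits_by_entry_id : id => limits["requests_per_minute"]
    if contains(keys(limits), "requests_per_minute")
  }
}
```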
