---
# generated by https://github.com/hashicorp/terraform-plugin-docs
page_title: "anthropic_rbac_group Data Source - Anthropic"
subcategory: ""
description: |-
  Reads an existing RBAC Group by ID.
---

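# anthropic_rbac_group (Data Source)

Reads an existing RBAC Group by ID and exposes its name, attached role IDs, source type, and timestamps.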

<!-- schema generated by tfplugindocs -->
## Schema

### Required

- `rbac_group_id` (String) ID of the RBAC Group.
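
A minimal sketch of a lookup by ID, assuming the `anthropic` provider is already declared and configured elsewhere in the module. The variable name, the `example` label, and the output name are hypothetical.

```terraform
# Assumption: the anthropic provider is declared and configured elsewhere.

# Hypothetical input variable holding the ID of an existing group.
variable "rbac_group_id" {
  type        = string
  description = "ID of the RBAC Group to read."
}

# Read the group; rbac_group_id is the only required argument.
data "anthropic_rbac_group" "example" {
  rbac_group_id = var.rbac_group_id
}

# Hypothetical output exposing one of the read-only attributes.
output "rbac_group_name" {
  value = data.anthropic_rbac_group.example.name
}
```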

### Read-Only

- `created_at` (String) RFC 3339 timestamp of when the RBAC Group was created.
- `id` (String) ID of the RBAC Group.
- `name` (String) Name of the RBAC Group. Names are not required to be unique.
- `role_ids` (List of String) IDs of the RBAC Roles attached to this RBAC Group. Role attachment is managed in the admin settings and is read-only through this API. A `null` value means role data was temporarily unavailable, not that the group has no roles; retry the read to distinguish it from an empty list.
- `source_type` (String) How the RBAC Group was created. Available values: `"direct"` for groups created directly (for example, in the organization's admin settings) and `"scim"` for groups provisioned by the identity provider.
- `updated_at` (String) RFC 3339 timestamp of when the RBAC Group was last updated.
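
Because a `null` `role_ids` differs from an empty list, a configuration may want to stop rather than treat the group as having no roles. One possible sketch uses a `postcondition`, assuming Terraform 1.2 or later and an `anthropic` provider configured elsewhere in the module. The variable name, the `checked` label, and the output names are hypothetical.

```terraform
# Assumptions: Terraform 1.2+ (for postcondition) and a configured anthropic provider.

# Hypothetical input variable holding the ID of an existing group.
variable "checked_group_id" {
  type        = string
  description = "ID of the RBAC Group to read."
}

data "anthropic_rbac_group" "checked" {
  rbac_group_id = var.checked_group_id

  lifecycle {
    # Fail the run when role data is unavailable (null); an empty list passes.
    postcondition {
      condition     = self.role_ids != null
      error_message = "Role data was temporarily unavailable. Retry the run."
    }
  }
}

# Hypothetical output: true when at least one role is attached.
output "group_has_roles" {
  value = length(data.anthropic_rbac_group.checked.role_ids) > 0
}

# Hypothetical output: true when the identity provider provisioned the group.
output "group_is_scim_provisioned" {
  value = data.anthropic_rbac_group.checked.source_type == "scim"
}
```

Failing on `null` is a deliberate choice here: substituting an empty list would make a temporary outage indistinguishable from a group with no roles.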
