---
# generated by https://github.com/hashicorp/terraform-plugin-docs
page_title: "anthropic_rbac_groups Data Source - Anthropic"
subcategory: ""
description: |-
  
---

# anthropic_rbac_groups (Data Source)

<!-- schema generated by tfplugindocs -->
## Schema

### Optional

- `max_items` (Number) Maximum number of items to fetch. If unset or 0, all items are fetched.
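
A minimal sketch of both ways to use `max_items`, assuming the Anthropic provider is already declared and configured elsewhere in the module. The labels `all` and `limited` and the value `10` are hypothetical.

```terraform
# Assumption: the provider is configured elsewhere in this module.

# max_items is unset, so all groups are fetched ("all" is a hypothetical label).
data "anthropic_rbac_groups" "all" {}

# Fetch at most 10 groups ("limited" and 10 are hypothetical choices).
data "anthropic_rbac_groups" "limited" {
  max_items = 10
}
```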

### Read-Only

- `items` (Attributes List) The RBAC Groups returned by the data source (see [below for nested schema](#nestedatt--items)).
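
Because `items` is a list of objects, it can be read with a `for` expression. One possible sketch, assuming the provider is already configured; the label `all` and both output names are hypothetical.

```terraform
# Assumption: the provider is configured elsewhere in this module.
data "anthropic_rbac_groups" "all" {}

# Hypothetical output: the ID of every group returned.
output "rbac_group_ids" {
  value = [for g in data.anthropic_rbac_groups.all.items : g.id]
}

# Hypothetical output: how many groups were returned.
output "rbac_group_count" {
  value = length(data.anthropic_rbac_groups.all.items)
}
```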

<a id="nestedatt--items"></a>
### Nested Schema for `items`

Read-Only:

- `created_at` (String) RFC 3339 timestamp of when the RBAC Group was created.
- `id` (String) ID of the RBAC Group.
- `name` (String) Name of the RBAC Group. Uniqueness is not enforced, so several groups can share the same name.
- `role_ids` (List of String) IDs of the RBAC Roles attached to this RBAC Group. Role attachment is managed in the admin settings and is read-only in this API. `null` means role data was temporarily unavailable, which is not the same as an empty list; retry to find out whether the group has any roles.
- `source_type` (String) How the RBAC Group was created: `"direct"` for groups created directly (for example, in the organization's admin settings), `"scim"` for groups provisioned by the identity provider. Available values: `"direct"`, `"scim"`.
- `updated_at` (String) RFC 3339 timestamp of when the RBAC Group was last updated.
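
The nested attributes have a few properties worth handling explicitly: `name` may repeat, `role_ids` may be `null`, and `source_type` separates directly created groups from SCIM-provisioned ones. The following is one possible sketch, assuming the provider is already configured and Terraform 1.2 or later is in use (required for `postcondition`). The label `checked` and all local and output names are hypothetical.

```terraform
# Assumptions: the provider is configured elsewhere; Terraform >= 1.2.
# "checked" is a hypothetical label.
data "anthropic_rbac_groups" "checked" {
  lifecycle {
    # Fail instead of treating unavailable role data as "no roles".
    postcondition {
      condition     = alltrue([for g in self.items : g.role_ids != null])
      error_message = "Role data was temporarily unavailable for at least one group; retry."
    }
  }
}

# All local names below are hypothetical.
locals {
  groups = data.anthropic_rbac_groups.checked.items

  # SCIM-provisioned groups, keyed by ID because names may repeat.
  scim_group_names_by_id = {
    for g in local.groups : g.id => g.name if g.source_type == "scim"
  }

  # The "..." grouping mode collects every ID sharing a name into a list,
  # which avoids a duplicate-key error when names collide.
  group_ids_by_name = { for g in local.groups : g.name => g.id... }

  # length() is safe here because the postcondition rejects null role_ids.
  group_ids_without_roles = [
    for g in local.groups : g.id if length(g.role_ids) == 0
  ]
}

# Hypothetical output combining the three views.
output "rbac_group_summary" {
  value = {
    scim_group_names_by_id  = local.scim_group_names_by_id
    group_ids_by_name       = local.group_ids_by_name
    group_ids_without_roles = local.group_ids_without_roles
  }
}
```

Failing on `null` keeps a temporary gap in role data from being mistaken for a group with no roles. A configuration that does not read `role_ids` can omit the `postcondition` block.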
