---
# generated by https://github.com/hashicorp/terraform-plugin-docs
page_title: "anthropic_rbac_role Data Source - Anthropic"
subcategory: ""
description: |-
  Reads an existing RBAC Role by its ID.
---

# anthropic_rbac_role (Data Source)

Reads an existing RBAC Role by its ID.

<!-- schema generated by tfplugindocs -->
## Schema

### Required

- `rbac_role_id` (String) ID of the RBAC Role to read.
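
A minimal sketch of a lookup, assuming the Anthropic provider is already installed and configured in the module. The variable name `lookup_role_id` and the local name `example` are hypothetical; only the data source type and the `rbac_role_id` argument come from this schema.

```terraform
# Assumption: the Anthropic provider is configured elsewhere in this module.

# Hypothetical input variable that supplies the role ID.
variable "lookup_role_id" {
  type        = string
  description = "ID of the RBAC Role to read."
}

# "example" is a hypothetical local name; rbac_role_id is the only required argument.
data "anthropic_rbac_role" "example" {
  rbac_role_id = var.lookup_role_id
}
```

Passing the ID through a variable keeps organization-specific values out of the configuration, for example `terraform plan -var="lookup_role_id=<role ID>"`.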

### Read-Only

- `created_at` (String) RFC 3339 datetime string indicating when the RBAC Role was created.
- `display_name` (String) Name of the RBAC Role. For a built-in role, this is Anthropic's name for the access that the role grants. Anthropic may change this name, so store the role's `id` instead when you need a lasting reference.
- `id` (String) ID of the RBAC Role.
- `source` (Attributes) Whether the RBAC Role is built-in or custom. More values of `type` may be added, so do not treat every role that is not `built_in` as `custom`. (see [below for nested schema](#nestedatt--source))
- `updated_at` (String) RFC 3339 datetime string indicating when the RBAC Role was last updated.
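
One way to consume these attributes is sketched here: `id` serves as the lasting reference, `display_name` is used only as a label, and an RFC 3339 timestamp is shortened with Terraform's built-in `formatdate` function. The sketch assumes the provider is already configured; the variable, local, and output names are hypothetical.

```terraform
# Assumption: the Anthropic provider is configured elsewhere in this module.
# The variable, data source, and output names below are hypothetical.
variable "report_role_id" {
  type = string
}

data "anthropic_rbac_role" "report" {
  rbac_role_id = var.report_role_id
}

# Stable identifier: suitable for storing or passing to other modules.
output "role_id" {
  value = data.anthropic_rbac_role.report.id
}

# Human-readable label: may change for built-in roles, so avoid matching on it.
output "role_label" {
  value = data.anthropic_rbac_role.report.display_name
}

# formatdate parses the RFC 3339 string and keeps only the calendar date.
output "role_updated_on" {
  value = formatdate("YYYY-MM-DD", data.anthropic_rbac_role.report.updated_at)
}
```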

<a id="nestedatt--source"></a>
### Nested Schema for `source`

Read-Only:

- `built_in` (Attributes) Anthropic provisions the RBAC Role, and the organization's administrators cannot change or delete it. (see [below for nested schema](#nestedatt--source--built_in))
- `custom` (Attributes) The organization's administrators can change and delete the RBAC Role. (see [below for nested schema](#nestedatt--source--custom))

<a id="nestedatt--source--built_in"></a>
### Nested Schema for `source.built_in`

No nested attributes are listed for this object.

<a id="nestedatt--source--custom"></a>
### Nested Schema for `source.custom`

No nested attributes are listed for this object.
