---
# generated by https://github.com/hashicorp/terraform-plugin-docs
page_title: "anthropic_rbac_role_permissions Data Source - Anthropic"
subcategory: ""
description: |-
  Lists the permissions granted to an RBAC role.
---

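# anthropic_rbac_role_permissions (Data Source)

Lists the permissions granted to an RBAC role. Each permission pairs an action with the resource it applies to.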

<!-- schema generated by tfplugindocs -->
## Schema

### Required

- `rbac_role_id` (String) ID of the RBAC Role.

### Optional

- `max_items` (Number) Maximum number of items to fetch. If unset or 0, all items are fetched.

### Read-Only

- `items` (Attributes List) Permissions returned for the role. (see [below for nested schema](#nestedatt--items))
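
A minimal sketch of how the arguments above fit together, assuming the provider is already configured. The variable `rbac_role_id`, the label `example`, the limit of 100, and the output name are hypothetical.

```terraform
# Hypothetical input: ID of an existing RBAC role.
variable "rbac_role_id" {
  type = string
}

# Assumes the provider is configured elsewhere in the module.
data "anthropic_rbac_role_permissions" "example" {
  rbac_role_id = var.rbac_role_id

  # Illustrative limit. Omit it, or set it to 0, to fetch every item.
  max_items = 100
}

# One action string per permission returned.
output "permission_actions" {
  value = [for item in data.anthropic_rbac_role_permissions.example.items : item.action]
}
```

When auditing a role's full access, leave `max_items` unset so that no permission is cut off by the limit.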

<a id="nestedatt--items"></a>
### Nested Schema for `items`

Read-Only:

- `action` (String) Action the permission grants on the resource.

  The possible values depend on the kind of resource:

  - An `organization` grant carries a product-feature entitlement (for
    example `chat`), an admin-panel permission entitlement (`permission_*`),
    or a blanket capability-access mode.
  - A `connector_tool` grant carries a tool-access action (`use` or
    `always_allow`).
  - A `connector_scope` grant carries the scope action `grant`: the role may
    receive the named OAuth scope when tokens are minted for the connector.
  - A `connector` or `all_connectors` grant carries a tool-access action, the
    scope action, or an authentication-method action (`interactive` or
    `managed`).

  There are two blanket capability-access modes, and neither grants
  model-access entitlements:

  - `capability_access_all` grants every product-feature entitlement except
    `inference_hooks_inspection`, which a role holds only through its own row.
  - `capability_access_all_ga` grants the subset of those entitlements that
    belong to stable features, evaluated at permission-check time.

  A consumer enumerating a role's per-feature grants should treat a blanket
  row as granting every product-feature entitlement it covers; otherwise it
  will under-report the role's effective access.
- `resource` (Attributes) What the permission applies to.

  A tagged union: the kind of resource (its `type`) determines which
  identifier fields are present. The nested schema exposes one attribute per
  kind rather than a `type` attribute. (see [below for nested schema](#nestedatt--items--resource))
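
The blanket-row rule for `action` can be sketched as follows. This data source does not list the product features, so the sketch assumes a hypothetical, caller-maintained map `product_features` from entitlement name to whether the feature is stable. It also assumes `resource.organization` is null on rows for other resource kinds. The remaining variable, local, and output names are hypothetical.

```terraform
# Hypothetical input: ID of an existing RBAC role.
variable "rbac_role_id" {
  type = string
}

# Assumption: caller-maintained map of entitlement name => is the feature stable?
variable "product_features" {
  type = map(bool)
}

data "anthropic_rbac_role_permissions" "example" {
  rbac_role_id = var.rbac_role_id
}

locals {
  # Assumption: `organization` is non-null only on organization grants.
  org_actions = [
    for item in data.anthropic_rbac_role_permissions.example.items : item.action
    if item.resource.organization != null
  ]

  has_all    = contains(local.org_actions, "capability_access_all")
  has_all_ga = contains(local.org_actions, "capability_access_all_ga")

  # A feature is held through its own row or through a blanket mode that
  # covers it. Blanket modes never cover inference_hooks_inspection.
  effective_features = [
    for name, is_stable in var.product_features : name
    if(
      contains(local.org_actions, name) ||
      (name != "inference_hooks_inspection" && (local.has_all || (local.has_all_ga && is_stable)))
    )
  ]
}

output "effective_features" {
  value = local.effective_features
}
```

Because `capability_access_all_ga` is resolved at permission-check time, the result is only as current as the stability flags in `product_features`.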

<a id="nestedatt--items--resource"></a>
### Nested Schema for `items.resource`

Read-Only:

- `all_connectors` (Attributes) The permission applies to all connectors. (see [below for nested schema](#nestedatt--items--resource--all_connectors))
- `connector` (Attributes) The permission applies to a single connector. (see [below for nested schema](#nestedatt--items--resource--connector))
- `connector_scope` (Attributes) The permission applies to one OAuth scope of a connector. (see [below for nested schema](#nestedatt--items--resource--connector_scope))
- `connector_tool` (Attributes) The permission applies to one tool of a connector. (see [below for nested schema](#nestedatt--items--resource--connector_tool))
- `organization` (Attributes) The permission applies to the organization. (see [below for nested schema](#nestedatt--items--resource--organization))

<a id="nestedatt--items--resource--all_connectors"></a>
### Nested Schema for `items.resource.all_connectors`

No attributes: the permission covers all connectors, so there is no identifier field.


<a id="nestedatt--items--resource--connector"></a>
### Nested Schema for `items.resource.connector`

Read-Only:

- `connector_id` (String) ID of the connector the permission applies to.


<a id="nestedatt--items--resource--connector_scope"></a>
### Nested Schema for `items.resource.connector_scope`

Read-Only:

- `connector_id` (String) ID of the connector the permission applies to.
- `scope` (String) OAuth scope the permission names. The role may receive this scope when
  tokens are minted for the connector.

  The encoding rule for `tool_name` also applies here: a scope that contains
  characters outside `[a-zA-Z0-9_-]` (or collides with a reserved form) is
  returned server-encoded in a stable `{prefix}_{32-hex}` form. OAuth scopes
  routinely contain `:` and `/`, so most are returned encoded.
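
A short sketch that groups a role's scope grants by connector, assuming `resource.connector_scope` is null on rows for other resource kinds. The variable, label, and output names are hypothetical.

```terraform
# Hypothetical input: ID of an existing RBAC role.
variable "rbac_role_id" {
  type = string
}

data "anthropic_rbac_role_permissions" "example" {
  rbac_role_id = var.rbac_role_id
}

# Map of connector ID => scopes, as returned (often in encoded form).
output "scopes_by_connector" {
  value = {
    for item in data.anthropic_rbac_role_permissions.example.items :
    # The trailing "..." collects all scopes that share a connector ID.
    item.resource.connector_scope.connector_id => item.resource.connector_scope.scope...
    # Assumption: `connector_scope` is non-null only on scope grants.
    if item.resource.connector_scope != null
  }
}
```

Comparing these values against a raw OAuth scope string will usually not match; since the encoded form is stable, compare against a previously returned value instead.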


<a id="nestedatt--items--resource--connector_tool"></a>
### Nested Schema for `items.resource.connector_tool`

Read-Only:

- `connector_id` (String) ID of the connector the permission applies to.
- `tool_name` (String) Published name of the connector tool the permission applies to.

  When the published name contains characters outside `[a-zA-Z0-9_-]` (or
  collides with a reserved form), it is server-encoded into a stable
  `{prefix}_{32-hex}` form: a shortened, readable prefix of the name followed
  by a hash. The published name cannot be recovered from the encoded form.
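
Since an encoded name cannot be reversed, it may help to flag such names in reports. This sketch uses a pattern-matching heuristic on the `{prefix}_{32-hex}` shape and assumes `resource.connector_tool` is null on rows for other resource kinds. The variable, label, field, and output names are hypothetical.

```terraform
# Hypothetical input: ID of an existing RBAC role.
variable "rbac_role_id" {
  type = string
}

data "anthropic_rbac_role_permissions" "example" {
  rbac_role_id = var.rbac_role_id
}

output "tool_grants" {
  value = [
    for item in data.anthropic_rbac_role_permissions.example.items : {
      connector_id = item.resource.connector_tool.connector_id
      tool_name    = item.resource.connector_tool.tool_name
      action       = item.action

      # Heuristic: true when the name ends in "_" plus 32 hex digits.
      looks_encoded = can(regex("_[0-9a-fA-F]{32}$", item.resource.connector_tool.tool_name))
    }
    # Assumption: `connector_tool` is non-null only on tool grants.
    if item.resource.connector_tool != null
  ]
}
```

`regex` raises an error when nothing matches, so wrapping it in `can` turns the check into a boolean.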


<a id="nestedatt--items--resource--organization"></a>
### Nested Schema for `items.resource.organization`

Read-Only:

- `organization_id` (String) UUID of the organization the permission applies to.
