---
# generated by https://github.com/hashicorp/terraform-plugin-docs
page_title: "anthropic_rbac_roles Data Source - Anthropic"
subcategory: ""
description: |-
  Lists RBAC Roles.
---

# anthropic_rbac_roles (Data Source)

Lists RBAC Roles, both built-in and custom.

<!-- schema generated by tfplugindocs -->
## Schema

### Optional

- `max_items` (Number) Maximum number of items to fetch. If unset or 0, all items are fetched.
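
A minimal sketch of both ways to use `max_items`, assuming the Anthropic provider is already configured elsewhere in the module. The labels `all` and `capped`, the output name, and the limit of 10 are hypothetical.

```terraform
# Assumption: the Anthropic provider is configured elsewhere in this module.

# Hypothetical label "all": max_items is unset, so every role is fetched.
data "anthropic_rbac_roles" "all" {}

# Hypothetical label "capped" and example limit: fetch at most 10 roles.
data "anthropic_rbac_roles" "capped" {
  max_items = 10
}

# Hypothetical output comparing how many roles each data source returned.
output "role_counts" {
  value = {
    all    = length(data.anthropic_rbac_roles.all.items)
    capped = length(data.anthropic_rbac_roles.capped.items)
  }
}
```

This schema does not specify the order of `items`, so leaving `max_items` unset is likely safer when you need to find a specific role.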

### Read-Only

- `items` (Attributes List) The RBAC Roles returned by the data source (see [below for nested schema](#nestedatt--items)).

<a id="nestedatt--items"></a>
### Nested Schema for `items`

Read-Only:

- `created_at` (String) RFC 3339 datetime string indicating when the RBAC Role was created.
- `display_name` (String) Name of the RBAC Role. For a built-in role, this is Anthropic's name for the access the role grants. Anthropic may change this name, so store the role's `id` when you need a lasting reference.
- `id` (String) ID of the RBAC Role.
- `source` (Attributes) Whether the RBAC Role is built-in or custom. More values of `type` may be added, so do not treat every role that is not `built_in` as `custom`. (see [below for nested schema](#nestedatt--items--source))
- `updated_at` (String) RFC 3339 datetime string indicating when the RBAC Role was last updated.
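
Because `display_name` can change, one option is to index roles by `id` and read the name only for display. This is a minimal sketch, assuming a configured provider; the variable `role_id`, the local `roles_by_id`, the label `all`, and the output name are hypothetical.

```terraform
# Hypothetical input: the stored, lasting reference to a role.
variable "role_id" {
  type        = string
  description = "ID of the RBAC Role to look up."
}

# Assumption: the Anthropic provider is configured elsewhere in this module.
data "anthropic_rbac_roles" "all" {}

locals {
  # Hypothetical local: a map from each role's id to the full role object.
  roles_by_id = {
    for role in data.anthropic_rbac_roles.all.items : role.id => role
  }
}

# Hypothetical output: the role's current name, or null if the id is absent.
output "role_display_name" {
  value = try(local.roles_by_id[var.role_id].display_name, null)
}
```

Keying on `id` means a rename changes only the output value, while the lookup itself keeps working.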

<a id="nestedatt--items--source"></a>
### Nested Schema for `items.source`

Read-Only:

- `built_in` (Attributes) Anthropic provisions the RBAC Role, and the organization's administrators cannot change or delete it (see [below for nested schema](#nestedatt--items--source--built_in)).
- `custom` (Attributes) The organization's administrators can change or delete the RBAC Role (see [below for nested schema](#nestedatt--items--source--custom)).

<a id="nestedatt--items--source--built_in"></a>
### Nested Schema for `items.source.built_in`

No attributes are listed for this object.

<a id="nestedatt--items--source--custom"></a>
### Nested Schema for `items.source.custom`

No attributes are listed for this object.
