---
# generated by https://github.com/hashicorp/terraform-plugin-docs
page_title: "anthropic_service_account Data Source - Anthropic"
subcategory: ""
description: |-
  A named, non-human identity within the caller's organization.
  A service account is purely an identity: a name plus an organization. Authorization
  is defined on whatever references the account (federation rules).
---

# anthropic_service_account (Data Source)

A named, non-human identity within the caller's organization.

A service account is purely an identity: a name plus an organization. Authorization
is defined on whatever references the account (federation rules).
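
## Example Usage

A minimal sketch of looking up an existing service account by ID and exposing its identity attributes. It assumes the Anthropic provider is already configured in the module; the variable name, the `example` label, and the output name are hypothetical.

```terraform
# Assumption: the Anthropic provider is configured elsewhere in this module.

# Hypothetical input holding the ID of an existing service account.
variable "service_account_id" {
  type        = string
  description = "ID of the service account to look up."
}

# Read the service account; a data source does not create or modify it.
data "anthropic_service_account" "example" {
  service_account_id = var.service_account_id
}

# Hypothetical output collecting the identity attributes.
output "service_account" {
  value = {
    id          = data.anthropic_service_account.example.id
    name        = data.anthropic_service_account.example.name
    description = data.anthropic_service_account.example.description
  }
}
```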



<!-- schema generated by tfplugindocs -->
## Schema

### Required

- `service_account_id` (String) ID of the service account.
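
Each data source instance takes a single `service_account_id`, so one way to read several accounts is Terraform's `for_each` meta-argument. This is a sketch that assumes a configured provider; the variable, label, and output names are hypothetical.

```terraform
# Assumption: the Anthropic provider is configured elsewhere in this module.

# Hypothetical input: a label of your choosing mapped to a service account ID.
variable "service_account_ids" {
  type = map(string)
}

# One lookup per map entry, addressed by the map key.
data "anthropic_service_account" "by_label" {
  for_each           = var.service_account_ids
  service_account_id = each.value
}

# Hypothetical output: label => org-level role.
output "service_account_roles" {
  value = {
    for label, account in data.anthropic_service_account.by_label :
    label => account.organization_role
  }
}
```

Keying the map by label keeps instance addresses stable when an ID changes.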

### Read-Only

- `archived_at` (String) When this service account was archived. If set, the service account is archived.
- `archived_by_actor_id` (String) Tagged ID (`user_`/`svac_`) of the actor that archived this service account.
- `created_at` (String) When this service account was created.
- `created_by_actor_id` (String) Tagged ID (`user_`/`svac_`) of the actor that created this service account.
- `description` (String) Optional free-text description.
- `id` (String) ID of the service account.
- `name` (String) Admin-chosen slug identifier.
- `organization_role` (String) Organization-level role. A token with the `org:admin` scope can do only what the service account's roles allow. Rules granting `org:admin` are managed in the Console. Available values: "admin", "developer".
- `updated_at` (String) When this service account was last updated.
- `updated_by_actor_id` (String) Tagged ID (`user_`/`svac_`) of the actor that last updated this service account.
