---
# generated by https://github.com/hashicorp/terraform-plugin-docs
page_title: "anthropic_service_accounts Data Source - Anthropic"
subcategory: ""
description: |-
  Lists service accounts.
---

# anthropic_service_accounts (Data Source)

Lists service accounts.

<!-- schema generated by tfplugindocs -->
## Schema

### Optional

- `include_archived` (Boolean) Whether to include archived service accounts. Defaults to `false`.
- `max_items` (Number) Maximum number of items to fetch. If unset or `0`, all items are fetched.
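
A minimal sketch of both optional arguments, assuming the provider is already configured elsewhere in the module. The label `capped` and the limit of 50 are hypothetical values chosen for illustration.

```terraform
# Assumption: the provider is configured elsewhere in this module.
# The label "capped" and the limit of 50 are hypothetical.
data "anthropic_service_accounts" "capped" {
  # Override the default (false) so archived accounts are returned too.
  include_archived = true

  # Fetch at most 50 items; omit this or set it to 0 to fetch all of them.
  max_items = 50
}
```

The schema does not state the order in which items are returned, so a capped result should not be relied on to contain any particular account.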

### Read-Only

- `items` (Attributes List) The service accounts returned by the data source (see [below for nested schema](#nestedatt--items)).
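
Because `items` is a list of objects, it can be read with ordinary Terraform list expressions. The following is a sketch, assuming a configured provider; the label `all` and both output names are hypothetical.

```terraform
# Assumption: the provider is configured elsewhere in this module.
# With no arguments, archived accounts are excluded and no limit applies.
data "anthropic_service_accounts" "all" {}

# Hypothetical output: how many service accounts were returned.
output "service_account_count" {
  value = length(data.anthropic_service_accounts.all.items)
}

# Hypothetical output: a splat expression collects one attribute per item.
output "service_account_names" {
  value = data.anthropic_service_accounts.all.items[*].name
}
```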

<a id="nestedatt--items"></a>
### Nested Schema for `items`

Read-Only:

- `archived_at` (String) If set, this service account is archived.
- `archived_by_actor_id` (String) Tagged ID (`user_`/`svac_`) of the actor that archived this service account.
- `created_at` (String) When this service account was created.
- `created_by_actor_id` (String) Tagged ID (`user_`/`svac_`) of the actor that created this service account.
- `description` (String) Optional free-text description.
- `id` (String) Tagged ID of the service account.
- `name` (String) Admin-chosen slug identifier.
- `organization_role` (String) Organization-level role. A token with the `org:admin` scope can do only what the service account's roles allow. Rules granting `org:admin` are managed in the Console.
  Available values: "admin", "developer".
- `updated_at` (String) When this service account was last updated.
- `updated_by_actor_id` (String) Tagged ID (`user_`/`svac_`) of the actor that last updated this service account.
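
The nested attributes can be combined to filter results on the Terraform side. This sketch separates active admin accounts from archived accounts. It assumes a configured provider. The label `audit`, the local `active_accounts`, and the output names are hypothetical.

```terraform
# Assumption: the provider is configured elsewhere in this module.
# The label "audit" is hypothetical.
data "anthropic_service_accounts" "audit" {
  include_archived = true
}

locals {
  # If archived_at is set, the service account is archived.
  active_accounts = [
    for sa in data.anthropic_service_accounts.audit.items : sa
    if sa.archived_at == null
  ]
}

# Hypothetical output: active accounts with the "admin" role, as id => name.
output "active_admins" {
  value = {
    for sa in local.active_accounts : sa.id => sa.name
    if sa.organization_role == "admin"
  }
}

# Hypothetical output: archived accounts, as id => ID of the archiving actor.
output "archived_by" {
  value = {
    for sa in data.anthropic_service_accounts.audit.items :
    sa.id => sa.archived_by_actor_id
    if sa.archived_at != null
  }
}
```

Both maps are keyed by `id` rather than `name`: an object-building `for` expression fails on duplicate keys, and the schema does not say that names are unique across active and archived accounts.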
