---
# generated by https://github.com/hashicorp/terraform-plugin-docs
page_title: "anthropic_skill Data Source - Anthropic"
subcategory: ""
description: |-
  Looks up a single skill by ID or by filter and exposes its metadata.
---

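# anthropic_skill (Data Source)

Looks up a single skill, either by `skill_id` or with the `find_one_by` filter, and exposes its metadata as read-only attributes.
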
<!-- schema generated by tfplugindocs -->
## Schema

### Optional

- `find_one_by` (Attributes) Filter criteria used to select a single skill (see [below for nested schema](#nestedatt--find_one_by)).
- `skill_id` (String) Unique identifier for the skill. The format and length of IDs may change over time.
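
A minimal sketch of a lookup by ID, assuming the Anthropic provider is already configured. The variable `skill_id` and the label `by_id` are hypothetical names chosen for illustration.

```terraform
# Hypothetical input variable: supply the ID of an existing skill.
variable "skill_id" {
  type        = string
  description = "ID of the skill to look up."
}

# "by_id" is an arbitrary local label.
data "anthropic_skill" "by_id" {
  skill_id = var.skill_id
}
```

The variable has no pattern or length validation because the ID format may change over time.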

### Read-Only

- `created_at` (String) ISO 8601 timestamp of when the skill was created.
- `display_name` (String) Human-readable, single-line label for the skill, up to 255 characters. Always set: if omitted at creation, it is derived from the `name` field in the SKILL.md frontmatter. Not guaranteed to be unique.
- `id` (String) Unique identifier for the skill. The format and length of IDs may change over time.
- `latest_version_id` (String) ID of the newest skill version, which is the version that `latest` references resolve to. Always set, because a skill holds at least one version.
- `source` (Attributes) Where the skill comes from (see [below for nested schema](#nestedatt--source)). Possible values of its nested `type` attribute:
  * `"custom"`: authored by the platform user; private to their workspace
  * `"anthropic"`: published by Anthropic; shared and read-only
  * `"anthropic_example"`: sample skill published by Anthropic
  * `"plugin"`: resolved from an installed plugin
- `updated_at` (String) ISO 8601 timestamp of when the skill was last updated.
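
The read-only attributes can be referenced like those of any other data source. One possible way to surface them is sketched here, assuming a configured provider; the variable `summary_skill_id`, the label `summary`, and the output `skill_summary` are hypothetical.

```terraform
# Hypothetical input variable holding the ID of an existing skill.
variable "summary_skill_id" {
  type = string
}

data "anthropic_skill" "summary" {
  skill_id = var.summary_skill_id
}

# Hypothetical output that collects several read-only attributes.
output "skill_summary" {
  value = {
    id             = data.anthropic_skill.summary.id
    name           = data.anthropic_skill.summary.display_name
    latest_version = data.anthropic_skill.summary.latest_version_id
    updated_at     = data.anthropic_skill.summary.updated_at
  }
}
```

Because `display_name` is not unique, `id` is the safer value to use as a key in downstream configuration.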

<a id="nestedatt--find_one_by"></a>
### Nested Schema for `find_one_by`

Optional:

- `source` (String) Filter skills by source. If provided, only skills from the specified source are returned:
  * `"custom"`: only return user-created skills
  * `"anthropic"`: only return Anthropic-created skills
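
A sketch of a filter-based lookup, assuming a configured provider and that exactly one skill matches the filter (the schema does not state what happens with zero or multiple matches). The label `custom_one` and the output `custom_skill_id` are hypothetical.

```terraform
data "anthropic_skill" "custom_one" {
  # find_one_by is a nested attribute, so it is assigned with "=" rather than
  # written as a block. Assumption: exactly one user-created skill exists.
  find_one_by = {
    source = "custom"
  }
}

# Hypothetical output exposing the ID of the matched skill.
output "custom_skill_id" {
  value = data.anthropic_skill.custom_one.id
}
```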


<a id="nestedatt--source"></a>
### Nested Schema for `source`

Read-Only:

- `type` (String) Where the skill comes from. Possible values:
  * `"custom"`: authored by the platform user; private to their workspace
  * `"anthropic"`: published by Anthropic; shared and read-only
  * `"anthropic_example"`: sample skill published by Anthropic
  * `"plugin"`: resolved from an installed plugin
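
Since `source` is an object, the value is read as `source.type`. As a sketch, assuming a configured provider and Terraform 1.2 or later (required for `postcondition`), a configuration could reject skills that are not user-authored. The variable `checked_skill_id` and the label `checked` are hypothetical.

```terraform
# Hypothetical input variable holding the ID of an existing skill.
variable "checked_skill_id" {
  type = string
}

data "anthropic_skill" "checked" {
  skill_id = var.checked_skill_id

  lifecycle {
    # Evaluated after the skill is read; raises an error for any other source type.
    postcondition {
      condition     = self.source.type == "custom"
      error_message = "Expected a skill whose source type is \"custom\"."
    }
  }
}
```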
