---
# generated by https://github.com/hashicorp/terraform-plugin-docs
page_title: "anthropic_skills Data Source - Anthropic"
subcategory: ""
description: |-
  Lists skills, optionally filtered by source.
---

# anthropic_skills (Data Source)

Lists skills, optionally filtered by source.

<!-- schema generated by tfplugindocs -->
## Schema

### Optional

- `max_items` (Number) Maximum number of items to fetch. If unset or 0, all items are fetched.
- `source` (String) Filter skills by source.

  If provided, only skills from the specified source will be returned:
  * `"custom"`: only return user-created skills
  * `"anthropic"`: only return Anthropic-created skills
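
A minimal sketch of both optional arguments, assuming the Anthropic provider is already configured elsewhere in the module. The labels `all` and `custom` and the limit of `50` are hypothetical values chosen for illustration.

```terraform
# Assumes the provider is configured elsewhere in this module.

# No arguments: no source filter and no item limit. The label "all" is hypothetical.
data "anthropic_skills" "all" {}

# Only user-created skills. The label "custom" is hypothetical.
data "anthropic_skills" "custom" {
  source    = "custom"
  max_items = 50 # Hypothetical limit; omit or set to 0 to fetch all items.
}
```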

### Read-Only

- `items` (Attributes List) The items returned by the data source (see [below for nested schema](#nestedatt--items))
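
Because `items` is a list of objects, standard Terraform list expressions should apply to it. A minimal sketch, assuming the provider is already configured; the label `all` and the output names are hypothetical.

```terraform
# Assumes the provider is configured elsewhere. The label "all" is hypothetical.
data "anthropic_skills" "all" {}

# Hypothetical output: the number of skills returned.
output "skill_count" {
  value = length(data.anthropic_skills.all.items)
}

# Hypothetical output: a splat expression collects the id of every item.
output "skill_ids" {
  value = data.anthropic_skills.all.items[*].id
}
```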

<a id="nestedatt--items"></a>
### Nested Schema for `items`

Read-Only:

- `created_at` (String) ISO 8601 timestamp of when the skill was created.
- `display_name` (String) Human-readable, single-line label for the Skill. Maximum 255 characters. Always set: derived from the `SKILL.md` frontmatter `name` when omitted at creation. Not unique.
- `id` (String) Unique identifier for the skill.

  The format and length of IDs may change over time.
- `latest_version_id` (String) ID of the newest Skill Version, which is what `latest` references resolve to. Always set, because a Skill holds at least one version.
- `source` (Attributes) Where the Skill comes from (see [below for nested schema](#nestedatt--items--source)).

  Possible values of the nested `type` attribute:
  * `"custom"`: authored by the platform user; private to their workspace
  * `"anthropic"`: published by Anthropic; shared and read-only
  * `"anthropic_example"`: Anthropic-published sample Skill
  * `"plugin"`: resolved from an installed plugin
- `updated_at` (String) ISO 8601 timestamp of when the skill was last updated.
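
Since `id` is unique and `display_name` is not, the two need different handling when used as map keys. A minimal sketch, assuming the provider is already configured; the label `all` and the output names are hypothetical.

```terraform
# Assumes the provider is configured elsewhere. The label "all" is hypothetical.
data "anthropic_skills" "all" {}

# Hypothetical output: id is unique, so it is safe as a plain map key.
output "latest_version_by_skill_id" {
  value = {
    for skill in data.anthropic_skills.all.items :
    skill.id => skill.latest_version_id
  }
}

# Hypothetical output: display_name can repeat, so the trailing "..." groups
# all matching IDs into a list under each name.
output "skill_ids_by_display_name" {
  value = {
    for skill in data.anthropic_skills.all.items :
    skill.display_name => skill.id...
  }
}
```

Without the `...` grouping symbol, Terraform reports a duplicate key error as soon as two skills share a `display_name`.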

<a id="nestedatt--items--source"></a>
### Nested Schema for `items.source`

Read-Only:

- `type` (String) Where the Skill comes from.

  Possible values:
  * `"custom"`: authored by the platform user; private to their workspace
  * `"anthropic"`: published by Anthropic; shared and read-only
  * `"anthropic_example"`: Anthropic-published sample Skill
  * `"plugin"`: resolved from an installed plugin
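
The `source` argument documents only `"custom"` and `"anthropic"`, so one way to select the other types is to filter on `source.type` after fetching. A minimal sketch, assuming the provider is already configured; the label `all` and the output names are hypothetical.

```terraform
# Assumes the provider is configured elsewhere. The label "all" is hypothetical.
data "anthropic_skills" "all" {}

# Hypothetical output: IDs of skills resolved from an installed plugin.
output "plugin_skill_ids" {
  value = [
    for skill in data.anthropic_skills.all.items :
    skill.id if skill.source.type == "plugin"
  ]
}

# Hypothetical output: skill IDs grouped into one list per source type.
output "skill_ids_by_source_type" {
  value = {
    for skill in data.anthropic_skills.all.items :
    skill.source.type => skill.id...
  }
}
```

Because this filter runs on the fetched list, setting `max_items` limits the items before the filter is applied, so matching skills beyond the limit would be left out.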
