---
# generated by https://github.com/hashicorp/terraform-plugin-docs
page_title: "anthropic_telemetry_destination Data Source - Anthropic"
subcategory: ""
description: |-
  An OpenTelemetry destination: an OTLP/HTTP endpoint, the request headers sent with every delivery to it, what the exported spans contain, and which workspaces it covers. A destination belongs to an organization. A workspace's spans go to every enabled destination that covers it.
---

# anthropic_telemetry_destination (Data Source)

An OpenTelemetry destination: an OTLP/HTTP endpoint, the request headers sent with every delivery to it, what the exported spans contain, and which workspaces it covers. A destination belongs to an organization. A workspace's spans go to every enabled destination that covers it.



<!-- schema generated by tfplugindocs -->
## Schema

### Required

- `destination_id` (String) ID of the destination (`tdst_...`).
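
A minimal sketch of a lookup, assuming the provider is already configured and the destination already exists. The variable name `destination_id` and the label `example` are hypothetical, and `startswith` needs Terraform 1.3 or later.

```terraform
# Hypothetical input variable that holds the ID of an existing destination.
variable "destination_id" {
  type        = string
  description = "ID of an existing telemetry destination (tdst_...)."

  validation {
    # Catch IDs of the wrong kind before the provider calls the API.
    condition     = startswith(var.destination_id, "tdst_")
    error_message = "The destination ID must start with tdst_."
  }
}

# "example" is an arbitrary local label.
data "anthropic_telemetry_destination" "example" {
  destination_id = var.destination_id
}
```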

### Read-Only

- `created_at` (String) Time the destination was created.
- `delivery_health` (Attributes) The most recent delivery results for this destination. (see [below for nested schema](#nestedatt--delivery_health))
- `display_name` (String) Human-readable name for the destination, or `null` if none was set.
- `endpoint_url` (String) The base URL of the destination's OTLP/HTTP endpoint, exactly as registered.

  The API appends the per-signal path, such as `/v1/traces`, on delivery, unless `traces.endpoint_url` is set.
- `header_names` (List of String) Names of the registered request headers. Header values are write-only and are never returned.
- `id` (String) ID of the destination (`tdst_...`).
- `state` (Attributes) Whether the destination receives deliveries. (see [below for nested schema](#nestedatt--state))

  Terraform does not change `state`. To re-enable a destination after the API disables it, use the Console or the API. For a destination that Terraform manages as a resource, `terraform apply -replace` also produces an enabled destination, but it deletes the old destination first, so export stops if the API refuses the new one.
- `traces` (Attributes) The destination's settings for the traces it receives. (see [below for nested schema](#nestedatt--traces))
- `updated_at` (String) Time of the last change to the destination's configuration or state. Changes to `delivery_health` don't change `updated_at`.

  An update that sets a header value always changes `updated_at`, even when the value is the same as before. Adding or removing a single workspace on the destination's list doesn't change `updated_at`, but an update to the destination that changes the list does.
- `workspaces` (Attributes) Which of the organization's workspaces the destination covers. (see [below for nested schema](#nestedatt--workspaces))
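
Because header values are never returned, a configuration can check only that a header is registered, not what it contains. The sketch below does that with a postcondition (Terraform 1.2 or later) and falls back to `id` when `display_name` is `null`. The `Authorization` header, the variable, and the output name are assumptions for illustration.

```terraform
# Hypothetical input variable.
variable "destination_id" {
  type = string
}

data "anthropic_telemetry_destination" "example" {
  destination_id = var.destination_id

  lifecycle {
    postcondition {
      # Assumption: the collector expects an Authorization header.
      # HTTP header names are case-insensitive, so compare in lowercase.
      # try() treats a null list as empty.
      condition     = contains(try([for h in self.header_names : lower(h)], []), "authorization")
      error_message = "The destination has no Authorization header registered."
    }
  }
}

# Hypothetical output: the display name when one is set, otherwise the ID.
output "destination_label" {
  value = coalesce(
    data.anthropic_telemetry_destination.example.display_name,
    data.anthropic_telemetry_destination.example.id,
  )
}
```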

<a id="nestedatt--delivery_health"></a>
### Nested Schema for `delivery_health`

Read-Only:

- `traces` (Attributes) The most recent results of span deliveries to this destination. (see [below for nested schema](#nestedatt--delivery_health--traces))

<a id="nestedatt--delivery_health--traces"></a>
### Nested Schema for `delivery_health.traces`

Read-Only:

- `last_error` (String) A message that describes the most recent failed delivery to the destination, or `null` if no delivery has failed yet.

  Examples are `temporary DNS failure`, `TLS failure`, `timeout`, `connection failure`, `invalid address`, `HTTP error (status 503)`, and `redirect (status 301)`. The message is `invalid address` both for a hostname that doesn't exist and for an address that isn't publicly routable. It never contains the endpoint's response body, a header value, a network address, or TLS details.

  `last_error` and `last_error_at` always change together. A later successful delivery doesn't clear them. If `last_success_at` is later than `last_error_at`, a delivery has succeeded since this failure.

  See the [OpenTelemetry export guide](https://platform.claude.com/docs/en/manage-claude/opentelemetry/api#delivery-errors) to learn the likely cause of each error.
- `last_error_at` (String) Time of the failure that `last_error` describes, or `null` if no delivery has failed yet. Changes together with `last_error`.
- `last_success_at` (String) Time of the most recent successful delivery to the destination, or `null` if no delivery has succeeded yet.
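
Since a successful delivery doesn't clear `last_error`, a non-null `last_error` alone doesn't mean that deliveries are still failing. One way to apply the timestamp rule is sketched below, assuming both timestamps are RFC 3339 strings (the format `timecmp` requires). The local and check names are hypothetical, and `check` blocks need Terraform 1.5 or later.

```terraform
# Hypothetical input variable.
variable "destination_id" {
  type = string
}

data "anthropic_telemetry_destination" "example" {
  destination_id = var.destination_id
}

locals {
  # try() yields null if a parent object is null.
  last_error      = try(data.anthropic_telemetry_destination.example.delivery_health.traces.last_error, null)
  last_error_at   = try(data.anthropic_telemetry_destination.example.delivery_health.traces.last_error_at, null)
  last_success_at = try(data.anthropic_telemetry_destination.example.delivery_health.traces.last_success_at, null)

  # No failure yet: not failing. A failure but no success yet: failing.
  # Otherwise failing unless the last success is strictly later than the last error.
  # Assumption: both timestamps are RFC 3339.
  failing = (
    local.last_error_at == null ? false :
    local.last_success_at == null ? true :
    timecmp(local.last_success_at, local.last_error_at) <= 0
  )
}

check "telemetry_delivery" {
  assert {
    condition     = !local.failing
    error_message = "No delivery has succeeded since the last failure: ${coalesce(local.last_error, "unknown")}."
  }
}
```

A failed `check` assertion is reported as a warning, so a delivery problem is visible without blocking the rest of the plan or apply.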



<a id="nestedatt--state"></a>
### Nested Schema for `state`

Read-Only:

- `disabled` (Attributes) (see [below for nested schema](#nestedatt--state--disabled))
- `enabled` (Attributes) (see [below for nested schema](#nestedatt--state--enabled))

<a id="nestedatt--state--disabled"></a>
### Nested Schema for `state.disabled`

Read-Only:

- `reason` (Attributes) Whether a caller or the API disabled the destination and, if the API did, why. (see [below for nested schema](#nestedatt--state--disabled--reason))

<a id="nestedatt--state--disabled--reason"></a>
### Nested Schema for `state.disabled.reason`

Read-Only:

- `caller` (Attributes) (see [below for nested schema](#nestedatt--state--disabled--reason--caller))
- `invalid_address` (Attributes) (see [below for nested schema](#nestedatt--state--disabled--reason--invalid_address))
- `redirect` (Attributes) (see [below for nested schema](#nestedatt--state--disabled--reason--redirect))
- `sustained_failure` (Attributes) (see [below for nested schema](#nestedatt--state--disabled--reason--sustained_failure))

<a id="nestedatt--state--disabled--reason--caller"></a>
### Nested Schema for `state.disabled.reason.caller`


<a id="nestedatt--state--disabled--reason--invalid_address"></a>
### Nested Schema for `state.disabled.reason.invalid_address`


<a id="nestedatt--state--disabled--reason--redirect"></a>
### Nested Schema for `state.disabled.reason.redirect`


<a id="nestedatt--state--disabled--reason--sustained_failure"></a>
### Nested Schema for `state.disabled.reason.sustained_failure`




<a id="nestedatt--state--enabled"></a>
### Nested Schema for `state.enabled`



<a id="nestedatt--traces"></a>
### Nested Schema for `traces`

Read-Only:

- `content_mode` (String) What the exported spans contain. Available values: `metadata_only`, `content`.
- `enabled` (Boolean) Whether the destination receives traces. A destination whose `enabled` is false keeps its other settings.
- `endpoint_url` (String) The full URL that the API posts traces to, exactly as registered, or `null` if the destination doesn't have one.

  When it is `null`, the API posts traces to the destination's `endpoint_url` with `/v1/traces` appended.
- `max_content_bytes` (Number) The maximum number of bytes of content that one exported span can contain, or `null` if only the API's maximum applies.

  Content means model prompts and responses, and tool inputs and outputs. The API shortens longer content to this size before it delivers the span. A destination whose `content_mode` is `metadata_only` keeps this value, but the limit takes effect only once `content_mode` is `content`.
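
The URL fallback and the content limit can be derived from these attributes. This sketch mirrors the rules described above, assuming the base `endpoint_url` has no trailing slash (how the API joins a URL that has one isn't stated here). The local and output names are hypothetical.

```terraform
# Hypothetical input variable.
variable "destination_id" {
  type = string
}

data "anthropic_telemetry_destination" "example" {
  destination_id = var.destination_id
}

locals {
  destination = data.anthropic_telemetry_destination.example
}

# Prefer traces.endpoint_url; otherwise append /v1/traces to the base URL.
# Assumption: the base URL does not end with "/".
output "traces_url" {
  value = coalesce(
    local.destination.traces.endpoint_url,
    "${local.destination.endpoint_url}/v1/traces",
  )
}

# True only when spans carry content and the destination sets its own limit.
output "own_content_limit_applies" {
  value = (
    local.destination.traces.content_mode == "content" &&
    local.destination.traces.max_content_bytes != null
  )
}
```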


<a id="nestedatt--workspaces"></a>
### Nested Schema for `workspaces`

Read-Only:

- `all` (Attributes) (see [below for nested schema](#nestedatt--workspaces--all))
- `exclude` (Attributes) (see [below for nested schema](#nestedatt--workspaces--exclude))
- `include` (Attributes) (see [below for nested schema](#nestedatt--workspaces--include))
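
None of the three members has nested attributes in this schema, so the data source appears to report the kind of coverage rather than the workspace list itself. A minimal sketch that reads the kind, assuming exactly one member is non-null; the variable and output names are hypothetical.

```terraform
# Hypothetical input variable.
variable "destination_id" {
  type = string
}

data "anthropic_telemetry_destination" "example" {
  destination_id = var.destination_id
}

# Assumption: only one of all, exclude, and include is set.
# one() errors if that assumption doesn't hold and several are set.
output "workspace_coverage" {
  value = one([
    for name, value in data.anthropic_telemetry_destination.example.workspaces :
    name if value != null
  ])
}
```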

<a id="nestedatt--workspaces--all"></a>
### Nested Schema for `workspaces.all`


<a id="nestedatt--workspaces--exclude"></a>
### Nested Schema for `workspaces.exclude`


<a id="nestedatt--workspaces--include"></a>
### Nested Schema for `workspaces.include`
