---
# generated by https://github.com/hashicorp/terraform-plugin-docs
page_title: "anthropic_telemetry_destinations Data Source - Anthropic"
subcategory: ""
description: |-
  
---

# anthropic_telemetry_destinations (Data Source)





<!-- schema generated by tfplugindocs -->
## Schema

### Optional

- `max_items` (Number) Maximum number of items to fetch. If unset or 0, all items are fetched.
- `workspace_ids` (List of String) Return only the destinations that cover at least one of these workspaces (`wrkspc_...`).

  Specify at most 100 IDs, which are sent as `workspace_ids[]`. A destination covers a workspace when its `workspaces.type` is `all`, when its `include` list contains the workspace, or when its `exclude` list doesn't contain it. Both enabled and disabled destinations can match. An ID that doesn't belong to one of the organization's workspaces matches no destination, not even one whose type is `all`. An empty list matches nothing.
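
A minimal sketch of both arguments, assuming the provider is configured elsewhere. The variable, the `filtered` label, the output name, and the limit of 50 are hypothetical.

```terraform
# Hypothetical input: the workspace IDs (wrkspc_...) to filter by.
variable "telemetry_workspace_ids" {
  type = list(string)

  # null leaves the argument unset.
  # An empty list would match nothing.
  default = null

  validation {
    # Accept null, or a list of at most 100 IDs.
    condition     = var.telemetry_workspace_ids == null ? true : length(var.telemetry_workspace_ids) <= 100
    error_message = "Specify at most 100 workspace IDs."
  }
}

# Assumes the provider is configured elsewhere; the "filtered" label is hypothetical.
data "anthropic_telemetry_destinations" "filtered" {
  workspace_ids = var.telemetry_workspace_ids
  max_items     = 50 # Hypothetical limit; unset or 0 fetches all items.
}

# Hypothetical output: the IDs of the matching destinations.
output "matching_destination_ids" {
  value = [for d in data.anthropic_telemetry_destinations.filtered.items : d.id]
}
```

The default is `null` rather than `[]` because an empty list is a filter that matches no destination.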

### Read-Only

- `items` (Attributes List) The telemetry destinations returned by the data source. (see [below for nested schema](#nestedatt--items))

<a id="nestedatt--items"></a>
### Nested Schema for `items`

Read-Only:

- `created_at` (String) Time the destination was created.
- `delivery_health` (Attributes) The most recent delivery results for this destination. (see [below for nested schema](#nestedatt--items--delivery_health))
- `display_name` (String) Human-readable name for the destination, or `null` if none was set.
- `endpoint_url` (String) The base URL of the destination's OTLP/HTTP endpoint, exactly as registered.

  The API appends the per-signal path, such as `/v1/traces`, on delivery, unless `traces.endpoint_url` is set.
- `header_names` (List of String) Names of the registered request headers. Header values are write-only and are never returned.
- `id` (String) The unique ID of the destination (`tdst_...`).
- `state` (Attributes) Whether the destination receives deliveries. (see [below for nested schema](#nestedatt--items--state))

  Terraform does not change `state`. To re-enable a destination after the API disables it, use the Console or the API. `terraform apply -replace` also produces an enabled destination, but it deletes the old one first, so export stops if the API refuses the new one.
- `traces` (Attributes) The destination's settings for the traces it receives. (see [below for nested schema](#nestedatt--items--traces))
- `updated_at` (String) Time of the last change to the destination's configuration or state. Changes to `delivery_health` don't affect it.

  An update that sets a header value always changes `updated_at`, even when the value is the same as before. Adding or removing a single workspace on the destination's list doesn't change `updated_at`, but an update to the destination that changes the list does.
- `workspaces` (Attributes) Which of the organization's workspaces the destination covers. (see [below for nested schema](#nestedatt--items--workspaces))
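
One way to read these attributes is to summarize each destination by its `id`. This sketch assumes the provider is configured elsewhere; the `summary` label, the output name, and its keys are hypothetical.

```terraform
# Assumes the provider is configured elsewhere; the "summary" label is hypothetical.
data "anthropic_telemetry_destinations" "summary" {}

# Hypothetical output: one summary object per destination, keyed by ID.
output "destination_summary" {
  value = {
    for d in data.anthropic_telemetry_destinations.summary.items : d.id => {
      # display_name is null when none was set, so fall back to the ID.
      name     = coalesce(d.display_name, d.id)
      endpoint = d.endpoint_url
      # Only header names are available; header values are never returned.
      headers    = d.header_names
      updated_at = d.updated_at
    }
  }
}
```

The map is keyed by `id` because it is unique, while `display_name` can be `null`.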

<a id="nestedatt--items--delivery_health"></a>
### Nested Schema for `items.delivery_health`

Read-Only:

- `traces` (Attributes) The most recent results of span deliveries to this destination. (see [below for nested schema](#nestedatt--items--delivery_health--traces))

<a id="nestedatt--items--delivery_health--traces"></a>
### Nested Schema for `items.delivery_health.traces`

Read-Only:

- `last_error` (String) A message that describes the most recent failed delivery to the destination, or `null` if no delivery has failed yet.

  Examples are `temporary DNS failure`, `TLS failure`, `timeout`, `connection failure`, `invalid address`, `HTTP error (status 503)`, and `redirect (status 301)`. The message is `invalid address` both for a hostname that doesn't exist and for an address that isn't publicly routable. It never contains the endpoint's response body, a header value, a network address, or TLS details.

  `last_error` and `last_error_at` always change together. A later successful delivery doesn't clear them. If `last_success_at` is later than `last_error_at`, a delivery has succeeded since this failure.

  See the [OpenTelemetry export guide](https://platform.claude.com/docs/en/manage-claude/opentelemetry/api#delivery-errors) to learn the likely cause of each error.
- `last_error_at` (String) Time of the failure that `last_error` describes, or `null` if no delivery has failed yet. Changes together with `last_error`.
- `last_success_at` (String) Time of the most recent successful delivery to the destination, or `null` if no delivery has succeeded yet.
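
Because a successful delivery doesn't clear `last_error`, a non-null error alone doesn't show that a destination is still failing. A minimal sketch that compares the two timestamps instead, assuming they are RFC 3339 strings, that `delivery_health.traces` is never `null`, and that Terraform 1.3 or later is in use (for `timecmp`). The `health` label, the local value, and the output name are hypothetical.

```terraform
# Assumes the provider is configured elsewhere; the "health" label is hypothetical.
data "anthropic_telemetry_destinations" "health" {}

locals {
  # Hypothetical local. Assumes delivery_health.traces is never null.
  trace_health = {
    for d in data.anthropic_telemetry_destinations.health.items :
    d.id => d.delivery_health.traces
  }
}

# Hypothetical output: destinations with no success since their last failure.
output "unrecovered_trace_errors" {
  value = {
    for id, h in local.trace_health : id => h.last_error
    if(
      # Never failed: skip. Failed and never succeeded: keep.
      # Otherwise keep unless the success is later (assumes RFC 3339 timestamps).
      h.last_error_at == null ? false : (
        h.last_success_at == null ? true : timecmp(h.last_success_at, h.last_error_at) <= 0
      )
    )
  }
}
```

The `null` checks come first so that `timecmp` only decides the result when both timestamps exist.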



<a id="nestedatt--items--state"></a>
### Nested Schema for `items.state`

Read-Only:

- `disabled` (Attributes) (see [below for nested schema](#nestedatt--items--state--disabled))
- `enabled` (Attributes) (see [below for nested schema](#nestedatt--items--state--enabled))
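
Since Terraform does not change `state`, a configuration can only report a disabled destination. A possible sketch, assuming that `state.disabled` is non-null only for a disabled destination and that Terraform 1.5 or later is in use (for `check` blocks). The `state` label, the local value, and the check name are hypothetical.

```terraform
# Assumes the provider is configured elsewhere; the "state" label is hypothetical.
data "anthropic_telemetry_destinations" "state" {}

locals {
  # Hypothetical local. Assumes state.disabled is null for enabled destinations.
  disabled_destination_ids = [
    for d in data.anthropic_telemetry_destinations.state.items : d.id
    if d.state.disabled != null
  ]
}

# Hypothetical check: fails when at least one destination is disabled.
check "telemetry_destinations_enabled" {
  assert {
    condition     = length(local.disabled_destination_ids) == 0
    error_message = "Disabled destinations: ${join(", ", local.disabled_destination_ids)}."
  }
}
```

A failed `check` assertion produces a warning and does not block the plan or apply.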

<a id="nestedatt--items--state--disabled"></a>
### Nested Schema for `items.state.disabled`

Read-Only:

- `reason` (Attributes) Whether a caller or the API disabled the destination and, if the API did, why. (see [below for nested schema](#nestedatt--items--state--disabled--reason))

<a id="nestedatt--items--state--disabled--reason"></a>
### Nested Schema for `items.state.disabled.reason`

Read-Only:

- `caller` (Attributes) (see [below for nested schema](#nestedatt--items--state--disabled--reason--caller))
- `invalid_address` (Attributes) (see [below for nested schema](#nestedatt--items--state--disabled--reason--invalid_address))
- `redirect` (Attributes) (see [below for nested schema](#nestedatt--items--state--disabled--reason--redirect))
- `sustained_failure` (Attributes) (see [below for nested schema](#nestedatt--items--state--disabled--reason--sustained_failure))
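
These attributes list no nested fields, so the reason appears to be given by which one is set. A minimal sketch under that assumption: at most one of the four is non-null, and `state.disabled` is `null` for enabled destinations. The `reasons` label and the output name are hypothetical.

```terraform
# Assumes the provider is configured elsewhere; the "reasons" label is hypothetical.
data "anthropic_telemetry_destinations" "reasons" {}

# Hypothetical output: the reason name for each disabled destination.
output "disabled_reasons" {
  value = {
    for d in data.anthropic_telemetry_destinations.reasons.items :
    # Keep the name of the non-null attribute (assumes at most one is set).
    d.id => one([
      for name, value in d.state.disabled.reason : name if value != null
    ])
    # Assumes state.disabled is null for enabled destinations.
    if d.state.disabled != null
  }
}
```

`one` returns `null` for an empty list and raises an error for more than one element, so a second non-null reason fails visibly.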

<a id="nestedatt--items--state--disabled--reason--caller"></a>
### Nested Schema for `items.state.disabled.reason.caller`


<a id="nestedatt--items--state--disabled--reason--invalid_address"></a>
### Nested Schema for `items.state.disabled.reason.invalid_address`


<a id="nestedatt--items--state--disabled--reason--redirect"></a>
### Nested Schema for `items.state.disabled.reason.redirect`


<a id="nestedatt--items--state--disabled--reason--sustained_failure"></a>
### Nested Schema for `items.state.disabled.reason.sustained_failure`




<a id="nestedatt--items--state--enabled"></a>
### Nested Schema for `items.state.enabled`



<a id="nestedatt--items--traces"></a>
### Nested Schema for `items.traces`

Read-Only:

- `content_mode` (String) What the exported spans contain. Available values: `metadata_only`, `content`.
- `enabled` (Boolean) Whether the destination receives traces. A destination whose `enabled` is `false` keeps its other settings.
- `endpoint_url` (String) The full URL that the API posts traces to, exactly as registered, or `null` if the destination doesn't have one.

  When it is `null`, the API posts traces to the destination's `endpoint_url` with `/v1/traces` appended.
- `max_content_bytes` (Number) Maximum number of bytes of content that one exported span can contain, or `null` if only the API's maximum applies.

  Content means model prompts and responses, and tool inputs and outputs. The API shortens longer content to this size before it delivers the span. A destination whose `content_mode` is `metadata_only` keeps this value, but the limit applies only once `content_mode` is `content`.
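
The fallback rules for the trace URL and the content limit can be sketched as follows. It assumes that `traces` is never `null` and that the path is appended by plain concatenation; how the API treats a trailing slash on the base URL is not modeled. The `traces` label, the output name, and its keys are hypothetical.

```terraform
# Assumes the provider is configured elsewhere; the "traces" label is hypothetical.
data "anthropic_telemetry_destinations" "traces" {}

# Hypothetical output: trace settings for destinations with traces.enabled set.
output "trace_settings" {
  value = {
    for d in data.anthropic_telemetry_destinations.traces.items : d.id => {
      # Prefer traces.endpoint_url, else append /v1/traces to the base URL
      # (assumes plain concatenation).
      url = coalesce(d.traces.endpoint_url, "${d.endpoint_url}/v1/traces")

      exports_content = d.traces.content_mode == "content"

      # The limit applies only when content_mode is "content".
      content_limit = d.traces.content_mode == "content" ? d.traces.max_content_bytes : null
    }
    if d.traces.enabled # Assumes traces is never null.
  }
}
```

`exports_content` separates the two cases in which `content_limit` is `null`: `content_mode` is `metadata_only`, or only the API's maximum applies.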


<a id="nestedatt--items--workspaces"></a>
### Nested Schema for `items.workspaces`

Read-Only:

- `all` (Attributes) (see [below for nested schema](#nestedatt--items--workspaces--all))
- `exclude` (Attributes) (see [below for nested schema](#nestedatt--items--workspaces--exclude))
- `include` (Attributes) (see [below for nested schema](#nestedatt--items--workspaces--include))
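
To see which kind of coverage each destination uses, a configuration could check which of the three attributes is set. This sketch assumes that exactly one of `all`, `exclude`, and `include` is non-null. The `coverage` label and the output name are hypothetical.

```terraform
# Assumes the provider is configured elsewhere; the "coverage" label is hypothetical.
data "anthropic_telemetry_destinations" "coverage" {}

# Hypothetical output: the coverage kind for each destination, keyed by ID.
output "workspace_coverage" {
  value = {
    for d in data.anthropic_telemetry_destinations.coverage.items :
    # Keep the name of the non-null attribute (assumes exactly one is set).
    d.id => one([
      for kind, value in d.workspaces : kind if value != null
    ])
  }
}
```

The nested schemas for `include` and `exclude` list no attributes, so the `workspace_ids` argument is the documented way to find the destinations that cover a specific workspace.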

<a id="nestedatt--items--workspaces--all"></a>
### Nested Schema for `items.workspaces.all`


<a id="nestedatt--items--workspaces--exclude"></a>
### Nested Schema for `items.workspaces.exclude`


<a id="nestedatt--items--workspaces--include"></a>
### Nested Schema for `items.workspaces.include`
