---
# generated by https://github.com/hashicorp/terraform-plugin-docs
page_title: "anthropic_workspace Data Source - Anthropic"
subcategory: ""
description: |-
  Reads an existing Anthropic Workspace by its ID.
---

# anthropic_workspace (Data Source)

Reads an existing Anthropic Workspace by its ID.

<!-- schema generated by tfplugindocs -->
## Schema

### Required

- `workspace_id` (String) ID of the Workspace.
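
A minimal lookup might look like the sketch below, which passes the one required argument and reads back two attributes. It assumes the provider is already configured elsewhere in the module. The variable, the `example` label, and the output names are hypothetical.

```terraform
# Hypothetical input variable; supply the ID of an existing Workspace.
variable "workspace_id" {
  type        = string
  description = "ID of the Workspace to read."
}

# Assumes the provider is configured elsewhere. "example" is an arbitrary label.
data "anthropic_workspace" "example" {
  workspace_id = var.workspace_id
}

# Hypothetical outputs exposing two read-only attributes.
output "workspace_name" {
  value = data.anthropic_workspace.example.name
}

output "workspace_created_at" {
  value = data.anthropic_workspace.example.created_at
}
```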

### Read-Only

- `archived_at` (String) RFC 3339 datetime string indicating when the Workspace was archived, or `null` if the Workspace is not archived.
- `compartment_id` (String) Identifier for this Workspace's encryption compartment. When you configure an AWS KMS customer-managed encryption key (CMEK) that isn't bound to a user profile, reference this value in your KMS key-policy condition so the key is scoped to this compartment. On GCP and Azure, Anthropic enforces the compartment binding automatically, so you do not need to reference this value in your key configuration. See the CMEK integration guide for the required key configuration. Unless your organization is on Claude Platform on AWS, that configuration includes a separate value used during key validation. On Claude Platform on AWS there is no separate validation value: your organization's own key is validated against this Workspace's `compartment_id` when the key is attached. If the key policy uses the compartment condition, add this value to the policy before attaching the key.
- `created_at` (String) RFC 3339 datetime string indicating when the Workspace was created.
- `data_residency` (Attributes) Data residency configuration. (see [below for nested schema](#nestedatt--data_residency))
- `display_color` (String) Hex color code representing the Workspace in the Anthropic Console.
- `external_key_id` (String) ID of the customer-managed encryption key (CMEK) configuration used for this Workspace. A key can be attached only if CMEK is enabled for your organization. When set, data stored for this Workspace is encrypted with the referenced key. Create key configurations with the External Keys API. On Claude Platform on AWS, the value for an AWS KMS key is the key's ARN, and your organization's own key must be a single-Region key in the same Region as the Workspace. If that key is outside the Workspace's AWS account, it can be attached only by updating an active Workspace. On that platform the key is validated against this Workspace when it is attached, so a key-policy problem is reported as an error on the request that attaches the key. This field is write-once: after a key is attached to a Workspace, it cannot be detached or replaced. To rotate key material, rotate the underlying key in your cloud KMS; the `external_key_id` stays the same.
- `id` (String) ID of the Workspace.
- `name` (String) Name of the Workspace.
- `tags` (Map of String) User-defined tags as string key-value pairs. Keys may not begin with `anthropic`.
- `user_profile_id` (String) ID of the user profile attached to the Workspace, or `null` if it has none. Every inference request through a Workspace that has a user profile must name that profile.
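
The sketch below shows one way these attributes could be combined: rejecting an archived Workspace through `archived_at`, and building a key-policy condition fragment from `compartment_id`. It assumes Terraform 1.2 or later (for `postcondition`). The condition key and the condition operator are left as hypothetical variables; take both from the CMEK integration guide. All variable, local, and output names are hypothetical.

```terraform
# Hypothetical input: ID of an existing Workspace.
variable "workspace_id" {
  type = string
}

# Hypothetical input: the key-policy condition key from the CMEK integration guide.
variable "compartment_condition_key" {
  type = string
}

# Hypothetical input: the key-policy condition operator from the CMEK integration guide.
variable "compartment_condition_operator" {
  type = string
}

data "anthropic_workspace" "active" {
  workspace_id = var.workspace_id

  lifecycle {
    # archived_at is null only while the Workspace is not archived.
    postcondition {
      condition     = self.archived_at == null
      error_message = "The Workspace is archived."
    }
  }
}

locals {
  # The parentheses make each variable's value the map key.
  compartment_condition = {
    (var.compartment_condition_operator) = {
      (var.compartment_condition_key) = data.anthropic_workspace.active.compartment_id
    }
  }
}

# JSON fragment for the "Condition" element of a KMS key-policy statement.
output "compartment_condition_json" {
  value = jsonencode(local.compartment_condition)
}
```

The fragment covers only the compartment value, so outside Claude Platform on AWS the key configuration would still need the separate validation value from the guide.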

<a id="nestedatt--data_residency"></a>
### Nested Schema for `data_residency`

Read-Only:

- `allowed_inference_geos` (List of String) Permitted inference geo values. The API value `unrestricted` means all geos are allowed; this provider represents it as the one-element list `["unrestricted"]`.
- `default_inference_geo` (String) Default inference geo applied when a request omits the parameter. Available values: `global`, `us`.
- `workspace_geo` (String) Geographic region for Workspace data storage. Immutable after creation. Available values: `us`.
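
Because `unrestricted` arrives as a list element, a check for one geo has to handle it separately. A minimal sketch follows, assuming `data_residency` is populated and that `allowed_inference_geos` can contain `us` (a value documented for `default_inference_geo`). The variable, local, and output names are hypothetical.

```terraform
# Hypothetical input: ID of an existing Workspace.
variable "workspace_id" {
  type = string
}

data "anthropic_workspace" "residency" {
  workspace_id = var.workspace_id
}

locals {
  # Assumption: data_residency is not null for this Workspace.
  allowed_geos = data.anthropic_workspace.residency.data_residency.allowed_inference_geos

  # The API value "unrestricted" appears as the list ["unrestricted"].
  unrestricted = contains(local.allowed_geos, "unrestricted")

  # Assumption: "us" is a valid entry in allowed_inference_geos.
  us_allowed = local.unrestricted || contains(local.allowed_geos, "us")
}

output "us_inference_allowed" {
  value = local.us_allowed
}

output "default_inference_geo" {
  value = data.anthropic_workspace.residency.data_residency.default_inference_geo
}
```

The sketch uses `contains` rather than `== ["unrestricted"]` because Terraform's equality operator requires matching types, and a bracketed literal is a tuple rather than a list.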
