---
# generated by https://github.com/hashicorp/terraform-plugin-docs
page_title: "anthropic_workspace_rate_limits Data Source - Anthropic"
subcategory: ""
description: |-
  Lists the rate limits of a workspace.
---

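# anthropic_workspace_rate_limits (Data Source)

Lists the rate limits of a workspace. By default only workspace-level overrides are returned; set `include_inherited` to also return the values inherited from the organization.
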
<!-- schema generated by tfplugindocs -->
## Schema

### Required

- `workspace_id` (String) The ID of the workspace whose rate limits are listed.

### Optional

- `group_type` (String) Filter by group type.
Available values: "batch", "files", "model_group", "skills", "token_count", "web_search".
- `include_inherited` (Boolean) Also list the limiter values the workspace inherits from the organization, including groups with no workspace-level override.
- `max_items` (Number) Maximum number of items to fetch. If unset or 0, all items are fetched.
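
A minimal sketch that combines the required and optional arguments. It assumes the provider is configured elsewhere; the variable, the `model_groups` label, the output name, and the limit of 50 are hypothetical choices for illustration.

```terraform
# Assumption: the anthropic provider and its credentials are configured elsewhere.

# Hypothetical input variable holding the workspace to inspect.
variable "workspace_id" {
  type = string
}

data "anthropic_workspace_rate_limits" "model_groups" {
  workspace_id = var.workspace_id

  # Return only entries for model families.
  group_type = "model_group"

  # Also return values inherited from the organization.
  include_inherited = true

  # Illustrative cap; omit or set to 0 to fetch all items.
  max_items = 50
}

# Hypothetical output exposing the raw entries.
output "model_group_rate_limits" {
  value = data.anthropic_workspace_rate_limits.model_groups.items
}
```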

### Read-Only

- `items` (Attributes List) The rate-limit entries returned for the workspace. (see [below for nested schema](#nestedatt--items))

<a id="nestedatt--items"></a>
### Nested Schema for `items`

Read-Only:

- `group` (Attributes) The rate-limit group this entry's limits apply to. (see [below for nested schema](#nestedatt--items--group))
- `limits` (Attributes List) The workspace's limiter values for this group. By default only the limiter types with a workspace-level override are listed. With `include_inherited` set to `true`, the limiter types the workspace inherits from the organization are listed too, each marked by `source`. (see [below for nested schema](#nestedatt--items--limits))
- `models` (List of String) Model names this entry's limits apply to, including aliases. `null` when `group.type` is not `"model_group"`. The list covers the models this workspace has access to, so it can differ between workspaces.
- `rate_limit_id` (String) The `id` of the organization's RateLimit entry this entry applies to.
- `workspace_id` (String) ID of the Workspace this entry applies to.
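
Because `models` is `null` outside model groups, expressions that iterate over it need a guard. The sketch below builds a lookup from model name to `rate_limit_id`. The variable, labels, and output name are hypothetical, and it assumes each model name appears in at most one entry.

```terraform
# Assumption: the anthropic provider is configured elsewhere.

# Hypothetical input variable.
variable "workspace_id" {
  type = string
}

data "anthropic_workspace_rate_limits" "all" {
  workspace_id      = var.workspace_id
  include_inherited = true
}

locals {
  # One map per entry, merged into a single map. Entries with null models are skipped.
  # Assumption: a model appears in one entry only; otherwise the last entry wins.
  rate_limit_id_by_model = merge({}, [
    for item in data.anthropic_workspace_rate_limits.all.items : {
      for model in distinct(item.models) : model => item.rate_limit_id
    } if item.models != null
  ]...)
}

# Hypothetical output name.
output "rate_limit_id_by_model" {
  value = local.rate_limit_id_by_model
}
```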

<a id="nestedatt--items--group"></a>
### Nested Schema for `items.group`

Read-Only:

- `batch` (Attributes) Always `batch`: the Message Batches API. (see [below for nested schema](#nestedatt--items--group--batch))
- `files` (Attributes) Always `files`: the Files API. (see [below for nested schema](#nestedatt--items--group--files))
- `model_group` (Attributes) Always `model_group`: a family of models. (see [below for nested schema](#nestedatt--items--group--model_group))
- `skills` (Attributes) Always `skills`: the Skills API. (see [below for nested schema](#nestedatt--items--group--skills))
- `token_count` (Attributes) Always `token_count`: the Token Count API. (see [below for nested schema](#nestedatt--items--group--token_count))
- `web_search` (Attributes) Always `web_search`: the Messages API web search tool. (see [below for nested schema](#nestedatt--items--group--web_search))

<a id="nestedatt--items--group--batch"></a>
### Nested Schema for `items.group.batch`

Read-Only:

- `id` (String) Opaque identifier of the rate-limit group (for example, `rlg_01VPTCmyiu5ZLsWkcxYG2pY8`). It is the same in every organization and never changes, unlike the entry's own identifier, which differs per organization.


<a id="nestedatt--items--group--files"></a>
### Nested Schema for `items.group.files`

Read-Only:

- `id` (String) Opaque identifier of the rate-limit group (for example, `rlg_01VPTCmyiu5ZLsWkcxYG2pY8`). It is the same in every organization and never changes, unlike the entry's own identifier, which differs per organization.


<a id="nestedatt--items--group--model_group"></a>
### Nested Schema for `items.group.model_group`

Read-Only:

- `display_name` (String) Human-readable name of the model group (for example, `Claude Sonnet 4.x`). For display only; it may change.
- `id` (String) Opaque identifier of the rate-limit group (for example, `rlg_01VPTCmyiu5ZLsWkcxYG2pY8`). It is the same in every organization and never changes, unlike the entry's own identifier, which differs per organization.
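
Since `display_name` may change and `id` does not, lookups are safer when keyed on `id`. A minimal sketch, assuming at most one entry matches a given group `id`; both variables, the labels, and the output names are hypothetical.

```terraform
# Assumption: the anthropic provider is configured elsewhere.

# Hypothetical input variables.
variable "workspace_id" {
  type = string
}

variable "model_group_id" {
  type        = string
  description = "Stable rate-limit group identifier."
}

data "anthropic_workspace_rate_limits" "model_groups" {
  workspace_id      = var.workspace_id
  group_type        = "model_group"
  include_inherited = true
}

locals {
  # Assumption: at most one entry matches. one() returns null when none does.
  selected_entry = one([
    for item in data.anthropic_workspace_rate_limits.model_groups.items : item
    if try(item.group.model_group.id, null) == var.model_group_id
  ])
}

# The display name is used only as a label, never as a key.
output "selected_group_label" {
  value = try(local.selected_entry.group.model_group.display_name, null)
}

output "selected_group_limits" {
  value = try(local.selected_entry.limits, null)
}
```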


<a id="nestedatt--items--group--skills"></a>
### Nested Schema for `items.group.skills`

Read-Only:

- `id` (String) Opaque identifier of the rate-limit group (for example, `rlg_01VPTCmyiu5ZLsWkcxYG2pY8`). It is the same in every organization and never changes, unlike the entry's own identifier, which differs per organization.


<a id="nestedatt--items--group--token_count"></a>
### Nested Schema for `items.group.token_count`

Read-Only:

- `id` (String) Opaque identifier of the rate-limit group (for example, `rlg_01VPTCmyiu5ZLsWkcxYG2pY8`). It is the same in every organization and never changes, unlike the entry's own identifier, which differs per organization.


<a id="nestedatt--items--group--web_search"></a>
### Nested Schema for `items.group.web_search`

Read-Only:

- `id` (String) Opaque identifier of the rate-limit group (for example, `rlg_01VPTCmyiu5ZLsWkcxYG2pY8`). It is the same in every organization and never changes, unlike the entry's own identifier, which differs per organization.



<a id="nestedatt--items--limits"></a>
### Nested Schema for `items.limits`

Read-Only:

- `org_limit` (Number) The organization-level value for the same limiter type, for reference. `null` when the organization has no limit configured for this limiter type.
- `source` (Attributes) Where `value` comes from. `organization` values are listed only when `include_inherited` is `true`, and then `value` equals `org_limit`. (see [below for nested schema](#nestedatt--items--limits--source))
- `type` (String) The limiter type (for example, `requests_per_minute` or `input_tokens_per_minute_cache_aware`).
- `value` (Number) The workspace's value for this limiter type: the workspace-level override when `source.type` is `workspace`, otherwise the organization's value.
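
To compare `value` with `org_limit`, the nested `limits` lists can be flattened into one row per limiter. In this sketch the variable, labels, output name, and the `org_minus_workspace` field are hypothetical.

```terraform
# Assumption: the anthropic provider is configured elsewhere.

# Hypothetical input variable.
variable "workspace_id" {
  type = string
}

data "anthropic_workspace_rate_limits" "all" {
  workspace_id      = var.workspace_id
  include_inherited = true
}

locals {
  # One row per (entry, limiter type) pair.
  limit_rows = flatten([
    for item in data.anthropic_workspace_rate_limits.all.items : [
      for limit in item.limits : {
        rate_limit_id = item.rate_limit_id
        type          = limit.type
        value         = limit.value
        org_limit     = limit.org_limit

        # Hypothetical derived field; null when the organization has no limit.
        org_minus_workspace = limit.org_limit == null ? null : limit.org_limit - limit.value
      }
    ]
  ])
}

# Hypothetical output name.
output "limit_rows" {
  value = local.limit_rows
}
```

For inherited rows the difference is zero, because `value` equals `org_limit`.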

<a id="nestedatt--items--limits--source"></a>
### Nested Schema for `items.limits.source`

Read-Only:

- `organization` (Attributes) Marks the source as `organization`: no workspace-level override is stored, so the organization's value applies. (see [below for nested schema](#nestedatt--items--limits--source--organization))
- `workspace` (Attributes) Marks the source as `workspace`: a workspace-level override is stored. (see [below for nested schema](#nestedatt--items--limits--source--workspace))

<a id="nestedatt--items--limits--source--organization"></a>
### Nested Schema for `items.limits.source.organization`

This object has no attributes.


<a id="nestedatt--items--limits--source--workspace"></a>
### Nested Schema for `items.limits.source.workspace`

This object has no attributes.
