---
# generated by https://github.com/hashicorp/terraform-plugin-docs
page_title: "anthropic_workspaces Data Source - Anthropic"
subcategory: ""
description: |-
  Lists the Workspaces in an organization.
---

# anthropic_workspaces (Data Source)
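
## Example Usage

A minimal sketch of reading this data source with no filters, assuming the `anthropic` provider is already installed and configured with credentials that can list Workspaces. The labels `all` and `workspace_names` are hypothetical.

```terraform
# Assumes the anthropic provider is configured elsewhere in this module.
# All arguments are optional, so the block can be left empty.
# "all" is a hypothetical label.
data "anthropic_workspaces" "all" {}

# Hypothetical output: the name of each returned Workspace.
output "workspace_names" {
  value = [for ws in data.anthropic_workspaces.all.items : ws.name]
}
```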





<!-- schema generated by tfplugindocs -->
## Schema

### Optional

- `ids` (List of String) Return only the Workspaces with these IDs (at most 100). `include_archived` and `include_default` still apply, and IDs of Workspaces the caller can't list are omitted. An empty list matches nothing.
- `include_archived` (Boolean) Whether to include archived Workspaces in the response.
- `include_default` (Boolean) Whether to include the organization's default Workspace in the response.
- `max_items` (Number) Maximum number of items to fetch. If unset or 0, all items are fetched.
- `user_profile_ids` (List of String) Return only the Workspaces that have one of these user profiles (`uprof_...`) attached (at most 10 IDs). An empty list matches nothing. The pagination parameter `before_id` isn't accepted with this filter; page forward with `after_id`. Neither parameter is an argument of this data source.
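
Because an empty list matches nothing, a module that treats a filter as optional may want to pass `null` (which Terraform treats as an unset argument) rather than `[]`. A minimal sketch, assuming a configured `anthropic` provider; the variable names, the `filtered` label, and the `max_items` value are hypothetical.

```terraform
# Hypothetical input: Workspace IDs to filter on (empty means "no filter").
variable "workspace_ids" {
  type    = list(string)
  default = []

  validation {
    condition     = length(var.workspace_ids) <= 100
    error_message = "At most 100 Workspace IDs are allowed."
  }
}

# Hypothetical input: user profile IDs to filter on (empty means "no filter").
variable "user_profile_ids" {
  type    = list(string)
  default = []

  validation {
    condition     = length(var.user_profile_ids) <= 10
    error_message = "At most 10 user profile IDs are allowed."
  }
}

# "filtered" is a hypothetical label.
data "anthropic_workspaces" "filtered" {
  # Pass null instead of [] so that an empty input leaves the filter unset.
  ids              = length(var.workspace_ids) > 0 ? var.workspace_ids : null
  user_profile_ids = length(var.user_profile_ids) > 0 ? var.user_profile_ids : null

  # These flags still apply when ids is set.
  include_archived = false
  include_default  = true

  # Illustrative cap; omit it or use 0 to fetch all items.
  max_items = 50
}
```

The `validation` blocks mirror the documented limits so that an oversized list is rejected before the data source is read.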

### Read-Only

- `items` (Attributes List) The items returned by the data source (see [below for nested schema](#nestedatt--items)).
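
Since `items` is a list, one way to look up a particular Workspace is to index it by `id` first. A minimal sketch, assuming a configured `anthropic` provider; the labels `indexed`, `workspaces_by_id`, and `workspace_created_at` are hypothetical.

```terraform
# "indexed" is a hypothetical label.
data "anthropic_workspaces" "indexed" {}

locals {
  # Hypothetical local: turn the list into a map keyed by Workspace ID.
  workspaces_by_id = {
    for ws in data.anthropic_workspaces.indexed.items : ws.id => ws
  }
}

# Hypothetical output: creation timestamp of each Workspace, keyed by ID.
output "workspace_created_at" {
  value = { for id, ws in local.workspaces_by_id : id => ws.created_at }
}
```

Keying on `id` avoids depending on list order, and avoids assuming that `name` is unique.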

<a id="nestedatt--items"></a>
### Nested Schema for `items`

Read-Only:

- `archived_at` (String) RFC 3339 datetime string indicating when the Workspace was archived, or `null` if the Workspace is not archived.
- `compartment_id` (String) Identifier for this Workspace's encryption compartment. When you configure an AWS KMS customer-managed encryption key (CMEK) that isn't bound to a user profile, reference this value in your KMS key-policy condition so the key is scoped to this compartment. On GCP and Azure, Anthropic enforces the compartment binding automatically, so you do not need to reference this value in your key configuration. See the CMEK integration guide for the required key configuration. Unless your organization is on Claude Platform on AWS, that configuration includes a separate value used during key validation. Claude Platform on AWS has no separate validation value: your organization's own key is validated against this Workspace's `compartment_id` when the key is attached. If the key policy uses the compartment condition, add this value to the policy before attaching the key.
- `created_at` (String) RFC 3339 datetime string indicating when the Workspace was created.
- `data_residency` (Attributes) Data residency configuration (see [below for nested schema](#nestedatt--items--data_residency)).
- `display_color` (String) Hex color code representing the Workspace in the Anthropic Console.
- `external_key_id` (String) ID of the customer-managed encryption key (CMEK) configuration used for this Workspace. Setting this field on a Workspace requires CMEK to be enabled for your organization. When set, data stored for this Workspace is encrypted with the referenced key. Create key configurations with the External Keys API. On Claude Platform on AWS, the value for an AWS KMS key is the key's ARN, and your organization's own key must be a single-Region key in the same Region as the Workspace. If that key is outside the Workspace's AWS account, it can be attached only by updating an active Workspace. On that platform the key is validated against this Workspace when it is attached, so a key-policy problem is reported as an error on the request that attaches it. This field is write-once: after a key is attached to a Workspace, it cannot be detached or replaced. To rotate key material, rotate the underlying key in your cloud KMS; the `external_key_id` stays the same.
- `id` (String) ID of the Workspace.
- `name` (String) Name of the Workspace.
- `tags` (Map of String) User-defined tags as string key-value pairs. Keys may not begin with `anthropic`.
- `user_profile_id` (String) ID of the user profile attached to the Workspace, or `null` if it has none. Every inference request through a Workspace that has a user profile must name that profile.
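
These attributes can be combined in `for` expressions, for example to collect compartment IDs before preparing a KMS key policy. A minimal sketch, assuming a configured `anthropic` provider. The labels and the `team = "platform"` tag are hypothetical.

```terraform
# "audit" is a hypothetical label.
data "anthropic_workspaces" "audit" {
  include_archived = true
}

# Hypothetical output: compartment IDs of non-archived Workspaces.
output "active_compartments" {
  value = {
    for ws in data.anthropic_workspaces.audit.items :
    ws.id => ws.compartment_id
    if ws.archived_at == null
  }
}

# Hypothetical output: the user profile that inference requests must name.
output "required_user_profiles" {
  value = {
    for ws in data.anthropic_workspaces.audit.items :
    ws.id => ws.user_profile_id
    if ws.user_profile_id != null
  }
}

# Hypothetical output: Workspaces carrying the hypothetical tag team = "platform".
# try() falls back to null when the tag, or the whole map, is absent.
output "platform_workspace_ids" {
  value = [
    for ws in data.anthropic_workspaces.audit.items :
    ws.id
    if try(ws.tags["team"], null) == "platform"
  ]
}
```

The key-policy condition itself is not shown here; its exact form comes from the CMEK integration guide.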

<a id="nestedatt--items--data_residency"></a>
### Nested Schema for `items.data_residency`

Read-Only:

- `allowed_inference_geos` (List of String) Permitted inference geo values. `unrestricted` means all geos are allowed. This attribute represents the API value `"unrestricted"` as the one-element list `["unrestricted"]`.
- `default_inference_geo` (String) Default inference geo applied when requests omit the parameter. Available values: `global`, `us`.
- `workspace_geo` (String) Geographic region for Workspace data storage. Immutable after creation. Available values: `us`.
